---
title: Claude Opus 5.6
url: https://platform.claude.com/docs/en/models/opus-5-6/overview
description: "Claude Opus 5.6 at a glance: what it's for, model IDs on every platform, context window, output limits, pricing, availability, and the guides and resources for building with it."
---

**Latest.** Released December 21, 2026.

For long-running agentic coding and knowledge work

Model ID: `claude-opus-5-6`

Context window: 1M tokens · Max output: 128K tokens · Input pricing: $4 / MTok · Output pricing: $20 / MTok

[Announcement](https://www.anthropic.com/claude-opus-5-6-and-sonnet-5-6) · [What’s new](https://platform.claude.com/docs/en/models/opus-5-6/whats-new-opus-5-6) · [Migration guide](https://platform.claude.com/docs/en/models/opus-5-6/migration-guide)

## Let Claude help you build with Claude Opus 5.6

Migrate an existing project:

```text
/claude-api migrate this project to claude-opus-5-6
```

Check what would break:

```text
/claude-api list what breaks moving to claude-opus-5-6. Don’t edit code.
```

Update prompts:

```text
/claude-api update this project’s prompts for claude-opus-5-6. Only fix behavior that I confirm.
```

Start fresh:

```text
/claude-api build a small app that uses claude-opus-5-6
```

## About Claude Opus 5.6

Claude Opus 5.6 is built for long-running agentic coding and knowledge work, and it’s the model to start with for most workloads. Typical uses include multihour autonomous coding agents, large-scale refactoring, complex systems engineering, vision-heavy workflows, and computer use. Adaptive [thinking](https://platform.claude.com/docs/en/build-with-claude/thinking) is always on, and you control its depth with [effort](https://platform.claude.com/docs/en/build-with-claude/effort).
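
The following minimal sketch builds a Messages API request body that sets effort explicitly. The `build_request` helper and the 16,000-token `max_tokens` value are hypothetical. Placing effort under `output_config` and leaving out a thinking setting are both assumptions, so confirm them in the effort and thinking guides before you rely on this shape.

```python
import json


def build_request(prompt: str, effort: str = "medium", max_tokens: int = 16_000) -> dict:
    """Hypothetical helper: assemble a request body without sending it."""
    return {
        "model": "claude-opus-5-6",
        "max_tokens": max_tokens,  # Illustrative value
        # ASSUMPTION: effort is passed as output_config.effort.
        "output_config": {"effort": effort},
        # ASSUMPTION: no thinking field is needed, because thinking is always on.
        "messages": [{"role": "user", "content": prompt}],
    }


body = build_request("Plan a refactor of the billing module.", effort="high")
print(json.dumps(body, indent=2))
```

The helper defaults to `medium`, which matches the model’s default effort on the Claude API. It also omits sampling parameters and prefill, since those settings can return a 400 error.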

Claude Opus 5.6 requires 30-day data retention unless your organization is eligible to use it with zero data retention. On the Claude API, a request that doesn’t meet this requirement returns a 400 error. If you use zero data retention or a cloud platform, check [Model-specific data retention requirements](https://platform.claude.com/docs/en/manage-claude/api-and-data-retention#model-specific-data-retention-requirements) first.
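
Resending the same request is unlikely to clear this 400 error, because it stems from your retention settings rather than a transient fault. The sketch below shows one way to fail fast on it. `send_with_retry`, `RequestRejected`, and the `send` callback are hypothetical names, and treating 429 and 5xx responses as retryable is an assumption.

```python
import time
from typing import Callable, Tuple


class RequestRejected(Exception):
    """Hypothetical error for responses that retrying won't fix, such as a 400."""


def send_with_retry(
    send: Callable[[], Tuple[int, str]],
    attempts: int = 3,
    base_delay: float = 1.0,
) -> str:
    """Call `send` (hypothetical; returns status and body) with exponential backoff."""
    for attempt in range(attempts):
        status, body = send()
        if status == 200:
            return body
        # ASSUMPTION: only 429 and 5xx responses are worth retrying.
        if status != 429 and status < 500:
            raise RequestRejected(f"HTTP {status}: {body}")
        # Wait before the next try, but not after the final one.
        if attempt < attempts - 1:
            time.sleep(base_delay * 2**attempt)
    raise RuntimeError(f"Gave up after {attempts} attempts")


# Stand-in transport that always returns a 400 with placeholder text.
try:
    send_with_retry(lambda: (400, "placeholder error body"))
except RequestRejected as error:
    print(error)  # HTTP 400: placeholder error body
```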

## Guides

<CardGroup cols={3}>
  <Card title="What’s new" icon="sparkle" href="https://platform.claude.com/docs/en/models/opus-5-6/whats-new-opus-5-6">
    Review the capabilities and breaking changes in Claude Opus 5.6.
  </Card>

  <Card title="Prompting" icon="lightbulb" href="https://platform.claude.com/docs/en/build-with-claude/prompt-engineering/prompting-claude-opus-5-6">
    Get the best results from Claude Opus 5.6.
  </Card>

  <Card title="Migration" icon="arrows-left-right" href="https://platform.claude.com/docs/en/models/opus-5-6/migration-guide">
    Move your code from an earlier model to Claude Opus 5.6.
  </Card>
</CardGroup>

## Specifications

### Model IDs

| Platform | Model ID |
| :---- | :---- |
| Claude API | `claude-opus-5-6` |
| [Amazon Bedrock (bedrock-runtime)](https://platform.claude.com/docs/en/build-with-claude/claude-on-amazon-bedrock-legacy) | `global.anthropic.claude-opus-5-6` |
| [Claude Models on Google Cloud (Google managed)](https://platform.claude.com/docs/en/build-with-claude/claude-models-on-google-cloud/google-managed) | `claude-opus-5-6` |
| [Microsoft Foundry](https://platform.claude.com/docs/en/build-with-claude/claude-in-microsoft-foundry) | `claude-opus-5-6` |
| [Claude Platform on AWS](https://platform.claude.com/docs/en/build-with-claude/claude-platform-on-aws) | `claude-opus-5-6` |
| [Claude Models on Google Cloud (Anthropic managed)](https://platform.claude.com/docs/en/build-with-claude/claude-models-on-google-cloud/anthropic-managed) | `claude-opus-5-6` |
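
Only Amazon Bedrock (bedrock-runtime) uses a different ID. If you deploy to more than one platform, a small lookup can keep that difference in one place. In this sketch, the model IDs come from the table, while the platform keys and the `model_id` helper are hypothetical.

```python
# Hypothetical platform keys; the values are the model IDs from the table.
MODEL_IDS = {
    "claude-api": "claude-opus-5-6",
    "bedrock-runtime": "global.anthropic.claude-opus-5-6",
    "google-cloud-google-managed": "claude-opus-5-6",
    "microsoft-foundry": "claude-opus-5-6",
    "claude-platform-aws": "claude-opus-5-6",
    "google-cloud-anthropic-managed": "claude-opus-5-6",
}


def model_id(platform: str) -> str:
    """Return the model ID for a platform key, or raise for an unknown key."""
    try:
        return MODEL_IDS[platform]
    except KeyError:
        raise ValueError(f"Unknown platform: {platform}") from None


print(model_id("bedrock-runtime"))  # global.anthropic.claude-opus-5-6
```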

### Pricing

| Feature | Value |
| :---- | :---- |
| Input | $4 / MTok |
| Output | $20 / MTok |
| [5m cache write](https://platform.claude.com/docs/en/build-with-claude/prompt-caching) | $5 / MTok |
| [1h cache write](https://platform.claude.com/docs/en/build-with-claude/prompt-caching) | $8 / MTok |
| [Cache read](https://platform.claude.com/docs/en/build-with-claude/prompt-caching) | $0.20 / MTok |
| [Batch API](https://platform.claude.com/docs/en/build-with-claude/batch-processing) | 50% discount on input and output |

[Full price list](https://platform.claude.com/docs/en/about-claude/pricing)
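
To see how these rates add up for one request, here is a rough cost estimator. The prices come from the table; the `estimate_cost` helper, its dictionary keys, and the sample token counts are hypothetical. The table doesn’t say how the batch discount combines with caching, so this sketch declines to estimate that case.

```python
from decimal import Decimal

# USD per million tokens, from the pricing table. The keys are hypothetical labels.
PRICE_PER_MTOK = {
    "input": Decimal("4"),
    "output": Decimal("20"),
    "cache_write_5m": Decimal("5"),
    "cache_write_1h": Decimal("8"),
    "cache_read": Decimal("0.20"),
}


def estimate_cost(tokens: dict, batch: bool = False) -> Decimal:
    """Hypothetical helper: sum token count times rate for each token type."""
    if batch and any(n and kind.startswith("cache") for kind, n in tokens.items()):
        # The table only defines the batch discount for input and output.
        raise ValueError("Check the full price list for batch plus caching")
    total = sum(
        (PRICE_PER_MTOK[kind] * n / 1_000_000 for kind, n in tokens.items()),
        Decimal(0),
    )
    return total / 2 if batch else total


# 0.08 (input) + 0.02 (cache read) + 0.10 (output)
cached = estimate_cost({"input": 20_000, "cache_read": 100_000, "output": 5_000})
print(f"${cached:.2f}")  # $0.20

# (0.08 + 0.10) with the 50% batch discount
batched = estimate_cost({"input": 20_000, "output": 5_000}, batch=True)
print(f"${batched:.2f}")  # $0.09
```

In the first example, the 100,000 cached tokens cost $0.02, compared with $0.40 at the base input rate.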

### Capabilities

| Feature | Value |
| :---- | :---- |
| [Context window](https://platform.claude.com/docs/en/build-with-claude/context-windows) | 1M tokens |
| Max output | 128K tokens |
| [Thinking](https://platform.claude.com/docs/en/build-with-claude/thinking) | Adaptive (always on) |
| [Default effort](https://platform.claude.com/docs/en/build-with-claude/effort) | `medium` |
| Comparative latency | Moderate |
| Input → output | Text and images → text |
| Reliable knowledge cutoff | Oct 2026 |
| Training data cutoff | Oct 2026 |
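
The context window and output limit together bound how long a response can be. This sketch assumes that 1M and 128K mean 1,000,000 and 128,000 tokens, and that input and output share the context window. The `output_budget` helper is hypothetical; the Models API is a better source for exact limits.

```python
# ASSUMPTION: decimal readings of "1M" and "128K".
CONTEXT_WINDOW = 1_000_000
MAX_OUTPUT = 128_000


def output_budget(input_tokens: int) -> int:
    """Hypothetical helper: largest output size that fits under both limits."""
    # ASSUMPTION: input and output tokens share the context window.
    remaining = CONTEXT_WINDOW - input_tokens
    if remaining <= 0:
        raise ValueError("Input leaves no room for output")
    return min(MAX_OUTPUT, remaining)


print(output_budget(200_000))  # 128000 (capped by max output)
print(output_budget(950_000))  # 50000 (capped by the context window)
```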

### Availability

| Feature | Value |
| :---- | :---- |
| [Status](https://platform.claude.com/docs/en/about-claude/model-deprecations) | Active (latest) |
| Released | December 21, 2026 |
| Retirement | Not sooner than December 21, 2027 |
| Platforms | Claude API, [Amazon Bedrock (bedrock-runtime)](https://platform.claude.com/docs/en/build-with-claude/claude-on-amazon-bedrock-legacy), [Claude Models on Google Cloud (Google managed)](https://platform.claude.com/docs/en/build-with-claude/claude-models-on-google-cloud/google-managed), [Microsoft Foundry](https://platform.claude.com/docs/en/build-with-claude/claude-in-microsoft-foundry), [Claude Platform on AWS](https://platform.claude.com/docs/en/build-with-claude/claude-platform-on-aws), [Claude Models on Google Cloud (Anthropic managed)](https://platform.claude.com/docs/en/build-with-claude/claude-models-on-google-cloud/anthropic-managed) |

On Microsoft Foundry, Claude Opus 5.6 requires the **Hosted on Anthropic** [hosting option](https://platform.claude.com/docs/en/build-with-claude/claude-in-microsoft-foundry#hosting-options).

## Compare models

| Model | Context | Max output | Price / MTok | Latency | Thinking | Default effort | Knowledge cutoff |
| :---- | :---- | :---- | :---- | :---- | :---- | :---- | :---- |
| [Claude Fable 5.2](https://platform.claude.com/docs/en/models/fable-5-2/overview) | 1M | 128K | $8 / $40 | Moderate | Adaptive (always on) | `high` | Jun 2026 |
| **Claude Opus 5.6** (this model) | 1M | 128K | $4 / $20 | Moderate | Adaptive (always on) | `medium` | Oct 2026 |
| [Claude Sonnet 5.6](https://platform.claude.com/docs/en/models/sonnet-5-6/overview) | 1M | 128K | $2 / $10 | Fast | Adaptive (always on) | `medium` | Oct 2026 |
| [Claude Haiku 5.5](https://platform.claude.com/docs/en/models/haiku-5-5/overview) | 1M | 128K | From $0.10 / $0.50 | Fastest | Adaptive | `medium` | Jun 2026 |

* **Context:** On the current tokenizer (introduced with Claude Opus 4.7), 1M tokens is roughly 555k words or 2.5M Unicode characters. Earlier models fit about 750k words in 1M tokens, or about 150k words in 200k tokens.
* **Max output:** Synchronous Messages API limit. On the Message Batches API, Claude Opus 5.5, Claude Opus 5, Claude Sonnet 5.5, Claude Sonnet 5, Claude Haiku 5.5, Claude Opus 4.8, Claude Opus 4.7, Claude Opus 4.6, and Claude Sonnet 4.6 support up to 300k output tokens with the `output-300k-2026-03-24` beta header.
* **Price / MTok:** Input / output, base price per million tokens. Batch API requests are 50% off. Prompt cache reads cost 10% of the base input price, with two exceptions: 2.5% on Claude Fable 5.2, Claude Mythos 5.2, Claude Fable 5.1, and Claude Mythos 5.1; and 5% on Claude Opus 5.6, Claude Opus 5.5, Claude Sonnet 5.6, and Claude Sonnet 5.5. See [Pricing](https://platform.claude.com/docs/en/about-claude/pricing) for the full list.
* **Latency:** Comparative latency, relative to the current lineup, as published in the models overview. Actual latency depends on prompt length, output length, and thinking effort.
* **Thinking:** Adaptive thinking lets the model decide how much to think, steered by effort. Extended thinking is the manual `budget_tokens` mode on earlier models.
* **Default effort:** The effort parameter’s default on the Claude API. Models without a value don’t support the parameter.
* **Knowledge cutoff:** The reliable knowledge cutoff, meaning the date through which the model’s knowledge is most extensive and reliable.
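
The context and price notes reduce to simple arithmetic, sketched below. The ratios and prices come from this page; the helper names, dictionary keys, and the 150,000-word sample are hypothetical. The sketch assumes the average words-per-token ratio scales linearly, so treat its token counts as rough estimates. Claude Haiku 5.5 is left out because its listed price is a starting price.

```python
# Approximate words per 1M tokens, from the Context note.
WORDS_PER_MTOK = {"current": 555_000, "earlier": 750_000}

# (base input price in USD per MTok, cache read share of that price)
INPUT_PRICING = {
    "Claude Fable 5.2": (8.00, 0.025),
    "Claude Opus 5.6": (4.00, 0.05),
    "Claude Sonnet 5.6": (2.00, 0.05),
}


def estimate_tokens(words: int, tokenizer: str = "current") -> int:
    """Hypothetical helper. ASSUMPTION: the average ratio scales linearly."""
    return round(words * 1_000_000 / WORDS_PER_MTOK[tokenizer])


def cache_read_price(model: str) -> float:
    """Hypothetical helper: cache read price in USD per MTok."""
    base, share = INPUT_PRICING[model]
    return base * share


print(estimate_tokens(150_000, "earlier"))  # 200000
print(estimate_tokens(150_000))  # 270270

for name in INPUT_PRICING:
    print(f"{name}: ${cache_read_price(name):.2f} / MTok")
# Claude Fable 5.2: $0.20 / MTok
# Claude Opus 5.6: $0.20 / MTok
# Claude Sonnet 5.6: $0.10 / MTok
```

By these ratios, the same text uses more tokens on the current tokenizer (the Pricing page puts the increase at approximately 30%, depending on the content), which is worth accounting for when you compare costs with earlier models.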

## Reference

<CardGroup cols={3}>
  <Card title="Request requirements" icon="check" href="https://platform.claude.com/docs/en/models/opus-5-6/migration-guide#request-requirements">
    Settings that can return a 400 error, such as forced tool use, prefill, and sampling parameters.
  </Card>

  <Card title="Preserved thinking" icon="brain" href="https://platform.claude.com/docs/en/build-with-claude/preserved-thinking">
    Why editing earlier turns can return a 400 error when you send thinking blocks back.
  </Card>

  <Card title="System prompt" icon="text" href="https://platform.claude.com/docs/en/release-notes/system-prompts/claude-opus-5-6">
    The system prompt Claude Opus 5.6 uses on claude.ai and the Claude apps.
  </Card>

  <Card title="Choosing the right model" icon="compass" href="https://platform.claude.com/docs/en/about-claude/models/choosing-a-model">
    How to weigh capabilities, speed, and cost.
  </Card>

  <Card title="Model IDs and versioning" icon="fingerprint" href="https://platform.claude.com/docs/en/about-claude/models/model-ids-and-versions">
    How model IDs, aliases, and pinned snapshots work.
  </Card>

  <Card title="Models API" icon="code" href="https://platform.claude.com/docs/en/api/models/list">
    How to query a model’s limits and capabilities from code.
  </Card>
</CardGroup>

## Additional resources

<CardGroup cols={3}>
  <Card title="System card" icon="file" href="https://www.anthropic.com/document/claude-opus-5-6-sonnet-5-6-system-card">
    Safety evaluations and deployment decisions for Claude Opus 5.6.
  </Card>

  <Card title="Announcement" icon="rocket" href="https://www.anthropic.com/claude-opus-5-6-and-sonnet-5-6">
    The Claude Opus 5.6 launch post on anthropic.com.
  </Card>
</CardGroup>